---
name: instrument-data-to-allotrope
description: Convert laboratory instrument output files (PDF, CSV, Excel, TXT) to Allotrope Simple Model (ASM) JSON format or flattened 2D CSV. Use this skill when scientists need to standardize instrument data for LIMS systems, data lakes, or downstream analysis. Supports auto-detection of instrument types. Outputs include full ASM JSON, flattened CSV for easy import, and exportable Python code for data engineers. Common triggers include converting instrument files, standardizing lab data, preparing data for upload to LIMS/ELN systems, or generating parser code for production pipelines.
---

# Instrument Data to Allotrope Converter

Convert instrument files into standardized Allotrope Simple Model (ASM) format for LIMS upload, data lakes, or handoff to data engineering teams.

> **Note: This is an Example Skill**
>
> This skill demonstrates how skills can support data engineering tasks such as automating schema transformations, parsing instrument outputs, and generating production-ready code.
>
> **To customize for your organization:**
> - Modify the `references/` files to include your company's specific schemas or ontology mappings
> - Use an MCP server to connect to systems that define your schemas (e.g., your LIMS, data catalog, or schema registry)
> - Extend the `scripts/` to handle proprietary instrument formats or internal data standards
>
> This pattern can be adapted for any data transformation workflow where you need to convert between formats or validate against organizational standards.

## Workflow Overview

1. **Detect instrument type** from file contents (auto-detect or user-specified)
2. **Parse file** using the allotropy library (native) or the flexible fallback parser
3. **Generate outputs**:
   - ASM JSON (full semantic structure)
   - Flattened CSV (2D tabular format)
   - Python parser code (for data engineer handoff)
4. **Deliver** files with summary and usage instructions

> **When Uncertain:** If you're unsure how to map a field to ASM (e.g., is this raw data or calculated? device setting or environmental condition?), ask the user for clarification. Refer to `references/field_classification_guide.md` for guidance, but when ambiguity remains, confirm with the user rather than guessing.
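
Step 1 (detection) can be approximated by scoring the file's text against per-vendor keywords and declining to guess when the score is low. This is a minimal sketch, not the logic in `scripts/convert_to_asm.py`: the `detect` helper, the keyword lists, and the `0.6` threshold are all hypothetical.

```python
# Hypothetical keyword signatures; real exports need verified header strings
SIGNATURES = {
    "BECKMAN_VI_CELL_BLU": ["viability", "viable cells", "cell type"],
    "THERMO_FISHER_NANODROP_EIGHT": ["a260", "a280", "260/280"],
}


def detect(text, min_score=0.6):
    """Hypothetical helper: return (vendor name or None, fraction of keywords found)."""
    lowered = text.lower()
    scores = {
        vendor: sum(keyword in lowered for keyword in keywords) / len(keywords)
        for vendor, keywords in SIGNATURES.items()
    }
    best = max(scores, key=scores.get)
    # None signals "ask the user" instead of guessing
    return (best if scores[best] >= min_score else None), scores[best]


print(detect("Sample,A260,A280,260/280"))  # ('THERMO_FISHER_NANODROP_EIGHT', 1.0)
```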

## Quick Start

```python
# Install requirements first (run in a shell, not in Python):
#   pip install allotropy pandas openpyxl pdfplumber --break-system-packages

# Core conversion
from allotropy.parser_factory import Vendor
from allotropy.to_allotrope import allotrope_from_file

# Convert with allotropy
asm = allotrope_from_file("instrument_data.csv", Vendor.BECKMAN_VI_CELL_BLU)
```
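
To deliver the result as a file, something like the following should work, assuming `asm` is a JSON-serializable dict. `write_asm` is a hypothetical helper; the `_asm.json` suffix follows the naming in Example 1.

```python
import json
from pathlib import Path


def write_asm(asm: dict, input_path: str, out_dir: str = ".") -> Path:
    """Hypothetical helper: save an ASM dict as <input stem>_asm.json."""
    out_path = Path(out_dir) / f"{Path(input_path).stem}_asm.json"
    # ensure_ascii=False keeps unit symbols such as "µL" readable in the file
    text = json.dumps(asm, indent=2, ensure_ascii=False)
    out_path.write_text(text, encoding="utf-8")
    return out_path
```

For example, `write_asm(asm, "instrument_data.csv")` writes `instrument_data_asm.json` to the current directory.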

## Output Format Selection

**ASM JSON (default)** - Full semantic structure with ontology URIs
- Best for: LIMS systems expecting ASM, data lakes, long-term archival
- Validates against Allotrope schemas

**Flattened CSV** - 2D tabular representation
- Best for: Quick analysis, Excel users, systems without JSON support
- Each measurement becomes one row with metadata repeated

**Both** - Generate both formats for maximum flexibility
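
The "one row per measurement, metadata repeated" rule can be sketched as follows. The helpers and the sample data are for illustration; `scripts/flatten_asm.py` and `references/flattening_guide.md` define the actual behavior.

```python
import csv
import io


def to_columns(doc: dict) -> dict:
    """Hypothetical helper: split {"value", "unit"} objects into two columns."""
    cols = {}
    for key, val in doc.items():
        name = key.replace(" ", "_")
        if isinstance(val, dict) and "value" in val:
            cols[name] = val["value"]
            cols[f"{name}_unit"] = val.get("unit", "")
        else:
            cols[name] = val
    return cols


def flatten(metadata: dict, measurements: list) -> str:
    """Hypothetical helper: one CSV row per measurement, metadata repeated."""
    rows = [{**to_columns(metadata), **to_columns(m)} for m in measurements]
    # Union of column names in first-seen order; missing cells are left empty
    columns = list(dict.fromkeys(key for row in rows for key in row))
    buf = io.StringIO()
    writer = csv.DictWriter(buf, fieldnames=columns, lineterminator="\n")
    writer.writeheader()
    writer.writerows(rows)
    return buf.getvalue()


# Placeholder data, not real instrument output
flat = flatten(
    {"equipment serial number": "SN-0001"},
    [
        {"sample identifier": "S1", "absorbance": {"value": 0.5, "unit": "mAU"}},
        {"sample identifier": "S2", "absorbance": {"value": 0.75, "unit": "mAU"}},
    ],
)
print(flat)
```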

## Calculated Data Handling

**IMPORTANT:** Separate raw measurements from calculated/derived values.

- **Raw data** → `measurement-document` (direct instrument readings)
- **Calculated data** → `calculated-data-aggregate-document` (derived values)

Calculated values MUST include traceability via `data-source-aggregate-document`:

```json
"calculated-data-aggregate-document": {
  "calculated-data-document": [{
    "calculated-data-identifier": "SAMPLE_B1_DIN_001",
    "calculated-data-name": "DNA integrity number",
    "calculated-result": {"value": 9.5, "unit": "(unitless)"},
    "data-source-aggregate-document": {
      "data-source-document": [{
        "data-source-identifier": "SAMPLE_B1_MEASUREMENT",
        "data-source-feature": "electrophoresis trace"
      }]
    }
  }]
}
```

**Common calculated fields by instrument type:**

| Instrument | Calculated Fields |
|------------|-------------------|
| Cell counter | Viability %, cell density dilution-adjusted values |
| Spectrophotometer | Concentration (from absorbance), 260/280 ratio |
| Plate reader | Concentrations from standard curve, %CV |
| Electrophoresis | DIN/RIN, region concentrations, average sizes |
| qPCR | Relative quantities, fold change |

See `references/field_classification_guide.md` for detailed guidance on raw vs. calculated classification.
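
A value derived from two readings, such as the 260/280 ratio, should cite both readings as data sources. The sketch below uses the space-separated field names the validator checks for; the helper, the identifiers, the `"A260/A280"` label, and the absorbance values are hypothetical.

```python
def ratio_260_280(calc_id: str, meas_260: dict, meas_280: dict) -> dict:
    """Hypothetical helper: build a calculated data document for A260/A280."""
    ratio = meas_260["absorbance"]["value"] / meas_280["absorbance"]["value"]
    return {
        "calculated data identifier": calc_id,
        "calculated data name": "A260/A280",  # assumed label
        "calculated result": {"value": ratio, "unit": "(unitless)"},
        "data source aggregate document": {
            # One entry per raw measurement that fed the calculation
            "data source document": [
                {
                    "data source identifier": m["measurement identifier"],
                    "data source feature": "absorbance",
                }
                for m in (meas_260, meas_280)
            ]
        },
    }


# Placeholder readings
a260 = {"measurement identifier": "S1_A260", "absorbance": {"value": 900.0, "unit": "mAU"}}
a280 = {"measurement identifier": "S1_A280", "absorbance": {"value": 500.0, "unit": "mAU"}}
doc = ratio_260_280("S1_RATIO_001", a260, a280)
print(doc["calculated result"]["value"])  # 1.8
```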

## Validation

Always validate ASM output before delivering to the user:

```bash
python scripts/validate_asm.py output.json
python scripts/validate_asm.py output.json --reference known_good.json  # Compare to reference
python scripts/validate_asm.py output.json --strict  # Treat warnings as errors
```

**Validation Rules:**
- Based on Allotrope ASM specification (December 2024)
- Last updated: 2026-01-07
- Source: https://gitlab.com/allotrope-public/asm

**Soft Validation Approach:**
Unknown techniques, units, or sample roles generate **warnings** (not errors) for forward compatibility. If Allotrope adds new values after December 2024, the validator flags them for manual verification instead of blocking them. Use `--strict` to treat these warnings as errors.
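
A minimal sketch of the warning-versus-error split, applied to units. `check_units` and the small `KNOWN_UNITS` set are hypothetical and do not reproduce the lists in `scripts/validate_asm.py`.

```python
KNOWN_UNITS = {"mAU", "%", "(unitless)"}  # hypothetical subset


def check_units(units, strict=False):
    """Hypothetical helper: return (errors, warnings) for unrecognized units."""
    findings = [f"Unknown unit: {u}" for u in units if u not in KNOWN_UNITS]
    # Strict mode promotes the same findings from warnings to errors
    return (findings, []) if strict else ([], findings)


print(check_units(["mAU", "foo"]))               # ([], ['Unknown unit: foo'])
print(check_units(["mAU", "foo"], strict=True))  # (['Unknown unit: foo'], [])
```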

**What it checks:**
- Correct technique selection (e.g., multi-analyte profiling vs plate reader)
- Field naming conventions (space-separated, not hyphenated)
- Calculated data has traceability (`data-source-aggregate-document`)
- Unique identifiers exist for measurements and calculated values
- Required metadata present
- Valid units and sample roles (with soft validation for unknown values)
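
Two of these checks (field naming and traceability) can be sketched as a recursive walk over the JSON tree. `find_issues`, the hyphen heuristic, and the `cube-structure` exception are assumptions here, not the rules implemented in `validate_asm.py`.

```python
ALLOWED_HYPHENATED = {"cube-structure"}  # assumed exception for data cubes


def find_issues(node, path="$"):
    """Hypothetical helper: list naming and traceability problems in an ASM tree."""
    issues = []
    if isinstance(node, dict):
        if "calculated result" in node and "data source aggregate document" not in node:
            issues.append(f"{path}: calculated value has no data source")
        for key, value in node.items():
            # Heuristic: hyphens and no spaces suggests hyphens used as separators
            if "-" in key and " " not in key and key not in ALLOWED_HYPHENATED:
                issues.append(f"{path}: hyphenated field name {key!r}")
            issues.extend(find_issues(value, f"{path}/{key}"))
    elif isinstance(node, list):
        for index, item in enumerate(node):
            issues.extend(find_issues(item, f"{path}/{index}"))
    return issues


example = {
    "measurement-document": [],
    "calculated data document": [{"calculated result": {"value": 9.5}}],
}
for issue in find_issues(example):
    print(issue)
```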

## Supported Instruments

See `references/supported_instruments.md` for the complete list. Key instruments:

| Category | Instruments |
|----------|-------------|
| Cell Counting | Vi-CELL BLU, Vi-CELL XR, NucleoCounter |
| Spectrophotometry | NanoDrop One/Eight/8000, Lunatic |
| Plate Readers | SoftMax Pro, EnVision, Gen5, CLARIOstar |
| ELISA | SoftMax Pro, BMG MARS, MSD Workbench |
| qPCR | QuantStudio, Bio-Rad CFX |
| Chromatography | Empower, Chromeleon |

## Detection & Parsing Strategy

### Tier 1: Native allotropy parsing (PREFERRED)
**Always try allotropy first.** Check available vendors directly:

```python
from allotropy.parser_factory import Vendor

# List all supported vendors
for v in Vendor:
    print(f"{v.name}")

# Common vendors:
# AGILENT_TAPESTATION_ANALYSIS  (for TapeStation XML)
# BECKMAN_VI_CELL_BLU
# THERMO_FISHER_NANODROP_EIGHT
# MOLDEV_SOFTMAX_PRO
# APPBIO_QUANTSTUDIO
# ... many more
```

**When the user provides a file, check if allotropy supports it before falling back to manual parsing.** The `scripts/convert_to_asm.py` auto-detection only covers a subset of allotropy vendors.
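
One way to do that check is to search the enum names for the instrument name the user gave, ignoring case and punctuation. `find_vendors` is a hypothetical helper, and the sample list is limited to the vendors named above.

```python
import re


def _squash(text: str) -> str:
    """Lowercase and drop everything except letters and digits."""
    return re.sub(r"[^a-z0-9]", "", text.lower())


def find_vendors(vendor_names, query: str) -> list:
    """Hypothetical helper: vendor names that contain the normalized query."""
    needle = _squash(query)
    return [name for name in vendor_names if needle in _squash(name)]


names = ["BECKMAN_VI_CELL_BLU", "MOLDEV_SOFTMAX_PRO", "APPBIO_QUANTSTUDIO"]
print(find_vendors(names, "Vi-CELL"))  # ['BECKMAN_VI_CELL_BLU']
```

With allotropy installed, pass `[v.name for v in Vendor]` as `vendor_names`. An empty result is only a hint, since enum names may not match the product name.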

### Tier 2: Flexible fallback parsing
**Only use if allotropy doesn't support the instrument.** This fallback:
- Does NOT generate `calculated-data-aggregate-document`
- Does NOT include full traceability
- Produces simplified ASM structure

The flexible parser relies on:
- Column name fuzzy matching
- Unit extraction from headers
- Metadata extraction from file structure
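
The first two techniques can be sketched with `difflib` for fuzzy matching and a regular expression for a trailing `(unit)` or `[unit]`. The canonical names, the `0.7` cutoff, and `parse_header` are assumptions, not the fallback parser's actual rules.

```python
import difflib
import re

CANONICAL = ["sample identifier", "viability", "average cell diameter"]  # hypothetical
HEADER = re.compile(r"^(?P<name>.*?)\s*(?:[(\[](?P<unit>[^)\]]+)[)\]])?$")


def parse_header(header: str):
    """Hypothetical helper: return (canonical name or None, unit or None)."""
    # Collapse newlines and repeated spaces so the pattern always matches
    match = HEADER.match(" ".join(header.split()))
    name = match["name"].lower().replace("_", " ")
    close = difflib.get_close_matches(name, CANONICAL, n=1, cutoff=0.7)
    return (close[0] if close else None), match["unit"]


print(parse_header("Viability (%)"))           # ('viability', '%')
print(parse_header("Avg cell diameter [um]"))  # ('average cell diameter', 'um')
```

A `None` name marks an unmapped column, which is a good point to ask the user rather than guess.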

### Tier 3: PDF extraction
For PDF-only files, extract tables using pdfplumber, then apply Tier 2 parsing.
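
A minimal sketch of the extraction step, assuming the first row of every table is its header (tables that continue across pages without repeating the header need extra handling). Both function names are hypothetical.

```python
def table_to_records(table):
    """Hypothetical helper: turn rows of cells into dicts keyed by the first row."""
    # Treat missing cells as empty strings and collapse whitespace in headers
    header = [" ".join((cell or "").split()) for cell in table[0]]
    return [
        dict(zip(header, (cell or "" for cell in row)))
        for row in table[1:]
        if any(row)  # skip fully empty rows
    ]


def extract_pdf_records(path):
    """Hypothetical helper: collect records from every table in the PDF."""
    import pdfplumber  # imported here because only the PDF tier needs it

    records = []
    with pdfplumber.open(path) as pdf:
        for page in pdf.pages:
            for table in page.extract_tables():
                if table:
                    records.extend(table_to_records(table))
    return records
```

The record keys are raw headers, so they still need the Tier 2 column matching and unit extraction.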

## Pre-Parsing Checklist

Before writing a custom parser, ALWAYS:

1. **Check if allotropy supports it** - Use the native parser if available
2. **Find a reference ASM file** - Check `references/examples/` (if present) or ask the user
3. **Review the instrument-specific guide** - Check `references/instrument_guides/` (if present)
4. **Validate against the reference** - Run `python scripts/validate_asm.py output.json --reference <file>`

## Common Mistakes to Avoid

| Mistake | Correct Approach |
|---------|------------------|
| Manifest written as an object | Use the manifest URL as a plain string |
| Lowercase detection types | Use "Absorbance" not "absorbance" |
| "emission wavelength setting" | Use "detector wavelength setting" for emission |
| All measurements in one document | Group by well/sample location |
| Missing procedure metadata | Extract ALL device settings per measurement |
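
Grouping by well or sample location might look like this sketch. It assumes each measurement stores its well under `sample document` → `location identifier`; check `references/asm_schema_overview.md` for the nesting your technique requires. `group_by_well` and the data are hypothetical.

```python
from collections import defaultdict


def group_by_well(measurements):
    """Hypothetical helper: one measurement aggregate document per well."""
    groups = defaultdict(list)
    for m in measurements:
        # Assumed location of the well identifier
        groups[m["sample document"]["location identifier"]].append(m)
    return [
        {"measurement aggregate document": {"measurement document": docs}}
        for docs in groups.values()
    ]


# Placeholder measurements: two reads of A1, one of A2
reads = [
    {"measurement identifier": mid, "sample document": {"location identifier": well}}
    for mid, well in [("M1", "A1"), ("M2", "A2"), ("M3", "A1")]
]
grouped = group_by_well(reads)
print(len(grouped))  # 2
```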

## Code Export for Data Engineers

Generate standalone Python scripts that scientists can hand off to data engineers:

```bash
# Export parser code
python scripts/export_parser.py --input "data.csv" --vendor "VI_CELL_BLU" --output "parser_script.py"
```

The exported script:
- Has no external dependencies beyond pandas/allotropy
- Includes inline documentation
- Can run in Jupyter notebooks
- Is production-ready for data pipelines

## File Structure

```
instrument-data-to-allotrope/
├── SKILL.md                          # This file
├── scripts/
│   ├── convert_to_asm.py            # Main conversion script
│   ├── flatten_asm.py               # ASM → 2D CSV conversion
│   ├── export_parser.py             # Generate standalone parser code
│   └── validate_asm.py              # Validate ASM output quality
└── references/
    ├── supported_instruments.md     # Full instrument list with Vendor enums
    ├── asm_schema_overview.md       # ASM structure reference
    ├── field_classification_guide.md # Where to put different field types
    └── flattening_guide.md          # How flattening works
```

## Usage Examples

### Example 1: Vi-CELL BLU file
```
User: "Convert this cell counting data to Allotrope format"
[uploads viCell_Results.xlsx]

Claude:
1. Detects Vi-CELL BLU (95% confidence)
2. Converts using allotropy native parser
3. Outputs:
   - viCell_Results_asm.json (full ASM)
   - viCell_Results_flat.csv (2D format)
   - viCell_parser.py (exportable code)
```

### Example 2: Request for code handoff
```
User: "I need to give our data engineer code to parse NanoDrop files"

Claude:
1. Generates self-contained Python script
2. Includes sample input/output
3. Documents all assumptions
4. Provides Jupyter notebook version
```

### Example 3: LIMS-ready flattened output
```
User: "Convert this ELISA data to a CSV I can upload to our LIMS"

Claude:
1. Parses plate reader data
2. Generates flattened CSV with columns:
   - sample_identifier, well_position, measurement_value, measurement_unit
   - instrument_serial_number, analysis_datetime, assay_type
3. Validates against common LIMS import requirements
```
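
Step 3 depends on the target LIMS. As a minimal sketch, assuming the only requirements are the seven columns listed above and a numeric `measurement_value` (both assumptions, as is the `lims_problems` name):

```python
import csv
import io

REQUIRED = [
    "sample_identifier", "well_position", "measurement_value", "measurement_unit",
    "instrument_serial_number", "analysis_datetime", "assay_type",
]


def lims_problems(csv_text: str) -> list:
    """Hypothetical helper: list missing columns or non-numeric values."""
    reader = csv.DictReader(io.StringIO(csv_text))
    missing = [col for col in REQUIRED if col not in (reader.fieldnames or [])]
    if missing:
        return [f"missing column: {col}" for col in missing]
    problems = []
    for row in reader:
        try:
            float(row["measurement_value"])
        except (TypeError, ValueError):  # TypeError covers short rows (None)
            problems.append(f"line {reader.line_num}: non-numeric measurement_value")
    return problems
```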

## Implementation Notes

### Installing allotropy
```bash
pip install allotropy --break-system-packages
```

### Handling parse failures
If native allotropy parsing fails:
1. Log the error for debugging
2. Fall back to the flexible parser
3. Report the reduced metadata completeness to the user
4. Suggest exporting a different format from the instrument
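
These four steps can be sketched as a wrapper that takes both parsers as callables. `convert_with_fallback` and the note wording are hypothetical.

```python
import logging

logger = logging.getLogger(__name__)


def convert_with_fallback(path, native, fallback):
    """Hypothetical helper: return (asm, notes for the user)."""
    try:
        return native(path), []
    except Exception:  # broad on purpose: any native failure triggers the fallback
        logger.exception("Native allotropy parsing failed for %s", path)
    notes = [
        "Fallback parser used: no calculated data and reduced traceability.",
        "Try exporting a different file format from the instrument.",
    ]
    return fallback(path), notes
```

For the native tier, pass something like `lambda p: allotrope_from_file(p, Vendor.BECKMAN_VI_CELL_BLU)`. Errors raised by the fallback propagate, so a file neither parser can read still fails visibly.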

### ASM Schema Validation
Validate output against Allotrope schemas when available:
```python
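import jsonschema
# Schema URLs in references/asm_schema_overview.md; check_schema is a hypothetical helper
def check_schema(asm: dict, schema: dict) -> None:
    jsonschema.validate(instance=asm, schema=schema)  # raises ValidationError on mismatch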
```
