# ASM Schema Overview

The Allotrope Simple Model (ASM) is a JSON-based standard for representing laboratory instrument data with semantic consistency.

## Core Concepts

### Structure
ASM uses a hierarchical document structure:
- **Manifest** - Links to ontologies and schemas
- **Data** - The actual measurement data organized by technique

### Key Components

```json
{
  "$asm.manifest": {
    "vocabulary": ["http://purl.allotrope.org/voc/afo/REC/2023/09/"],
    "contexts": ["http://purl.allotrope.org/json-ld/afo-context-REC-2023-09.jsonld"]
  },
  "<technique>-aggregate-document": {
    "device-system-document": { ... },
    "<technique>-document": [
      {
        "measurement-aggregate-document": {
          "measurement-document": [ ... ]
        }
      }
    ]
  }
}
```
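The nesting above can be generated for any technique by substituting its name for the `<technique>` placeholder. This is a minimal sketch that copies the hyphenated key spelling and manifest URLs from the outline. The helper `make_asm_skeleton` is hypothetical, and the exact key spelling should be checked against the target schema.

```python
def make_asm_skeleton(technique, device_system, measurements):
    """Hypothetical helper: nest measurements in the layout outlined above."""
    return {
        "$asm.manifest": {
            "vocabulary": ["http://purl.allotrope.org/voc/afo/REC/2023/09/"],
            "contexts": [
                "http://purl.allotrope.org/json-ld/afo-context-REC-2023-09.jsonld"
            ],
        },
        # Assumption: hyphenated keys, as in the outline; verify against the schema
        f"{technique}-aggregate-document": {
            "device-system-document": device_system,
            f"{technique}-document": [
                {
                    "measurement-aggregate-document": {
                        "measurement-document": list(measurements)
                    }
                }
            ],
        },
    }


# Illustrative values only
asm = make_asm_skeleton(
    "cell-counting",
    device_system={},
    measurements=[{"viability": {"value": 95.2, "unit": "%"}}],
)
```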

## Required Metadata Documents

### data system document
Every ASM output MUST include this document, with the following fields:
- `ASM file identifier`: Output filename
- `data system instance identifier`: System ID or "N/A"
- `file name`: Source input filename
- `UNC path`: Path to source file
- `ASM converter name`: Parser identifier (e.g., "allotropy_beckman_coulter_biomek")
- `ASM converter version`: Version string
- `software name`: Instrument software that generated the source file
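Several of these fields can be derived from the source path. In this minimal sketch, the helper name, the example path, the version string, the software name, and the `<stem>.json` output naming rule are all hypothetical.

```python
from pathlib import PureWindowsPath


def build_data_system_document(source_path, converter, version, software, system_id=None):
    """Hypothetical helper: fill in the required data system document fields."""
    source = PureWindowsPath(source_path)  # parses UNC paths on any OS
    return {
        # Assumption: the output file reuses the input name with a .json extension
        "ASM file identifier": f"{source.stem}.json",
        "data system instance identifier": system_id or "N/A",
        "file name": source.name,
        "UNC path": str(source),
        "ASM converter name": converter,
        "ASM converter version": version,
        "software name": software,
    }


# Hypothetical path, version, and software name
data_system = build_data_system_document(
    r"\\server\share\run1.csv",
    converter="allotropy_beckman_coulter_biomek",
    version="0.0.1",
    software="Example Instrument Software",
)
```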

### device system document
Every ASM output MUST include this document, with the following fields:
- `equipment serial number`: Main instrument serial
- `product manufacturer`: Vendor name
- `device document`: Array of sub-components (probes, pods, etc.)
  - `device type`: Standardized type (e.g., "liquid handler probe head")
  - `device identifier`: Logical name (e.g., "Pod1", not serial number)
  - `equipment serial number`: Component serial
  - `product manufacturer`: Component vendor
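Because required fields exist at two levels (the instrument and each sub-component), a presence check has to visit both. This sketch uses only the field names listed here; the function name and the serial numbers are hypothetical, and it checks presence only, not values.

```python
SYSTEM_FIELDS = {"equipment serial number", "product manufacturer", "device document"}
COMPONENT_FIELDS = {
    "device type",
    "device identifier",
    "equipment serial number",
    "product manufacturer",
}


def missing_device_fields(doc):
    """Hypothetical helper: list absent fields, tagging components by index."""
    missing = sorted(SYSTEM_FIELDS - doc.keys())
    for i, component in enumerate(doc.get("device document", [])):
        for field in sorted(COMPONENT_FIELDS - component.keys()):
            missing.append(f"device document[{i}].{field}")
    return missing


# Hypothetical serials and vendor; the component omits its manufacturer
device_system = {
    "equipment serial number": "SN-0001",
    "product manufacturer": "Example Vendor",
    "device document": [
        {
            "device type": "liquid handler probe head",
            "device identifier": "Pod1",
            "equipment serial number": "SN-0002",
        }
    ],
}
problems = missing_device_fields(device_system)
```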

## Available ASM Techniques

The official ASM repository includes **65 technique schemas**:

```
absorbance, automated-reactors, balance, bga, binding-affinity, bulk-density,
cell-counting, cell-culture-analyzer, chromatography, code-reader, conductance,
conductivity, disintegration, dsc, dvs, electronic-lab-notebook,
electronic-spectrometry, electrophoresis, flow-cytometry, fluorescence,
foam-height, foam-qualification, fplc, ftir, gas-chromatography, gc-ms, gloss,
hot-tack, impedance, lc-ms, light-obscuration, liquid-chromatography,
loss-on-drying, luminescence, mass-spectrometry, metabolite-analyzer,
multi-analyte-profiling, nephelometry, nmr, optical-imaging, optical-microscopy,
osmolality, oven-kf, pcr, ph, plate-reader, pressure-monitoring, psd, pumping,
raman, rheometry, sem, solution-analyzer, specific-rotation, spectrophotometry,
stirring, surface-area-analysis, tablet-hardness, temperature-monitoring,
tensile-test, thermogravimetric-analysis, titration, ultraviolet-absorbance,
x-ray-powder-diffraction
```

See: https://gitlab.com/allotrope-public/asm/-/tree/main/json-schemas/adm

## Common ASM Schemas by Technique

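Details for frequently used techniques follow. Field names are written here in hyphenated form, whereas the required metadata fields above use spaces; confirm the exact key spelling and unit in each schema.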

### Cell Counting
Schema: `cell-counting/REC/2024/09/cell-counting.schema.json`

Key fields:
- `viable-cell-density` (cells/mL)
- `viability` (percentage)
- `total-cell-count`
- `dead-cell-count`
- `cell-diameter-distribution-datum`
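The count fields and `viability` are related, which allows a quick consistency check on parsed data. This sketch assumes viability is the live fraction of all counted cells; the function name, tolerance, and counts are hypothetical, and instruments may compute the reported value differently.

```python
def viability_is_consistent(total_count, dead_count, reported_viability, tolerance=0.5):
    """Hypothetical check: compare reported viability (%) with the counts."""
    if total_count <= 0:
        raise ValueError("total-cell-count must be positive")
    # Assumption: viability = live cells / total cells, as a percentage
    expected = 100 * (total_count - dead_count) / total_count
    return abs(expected - reported_viability) <= tolerance


# 952 of 1000 cells are live, so 95.2 % is consistent
ok = viability_is_consistent(1000, 48, 95.2)
```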

### Spectrophotometry (UV-Vis)
Schema: `spectrophotometry/REC/2024/06/spectrophotometry.schema.json`

Key fields:
- `absorbance` (dimensionless)
- `wavelength` (nm)
- `transmittance` (percentage)
- `pathlength` (cm)
- `concentration` with units
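These fields are linked by two standard relations: absorbance is `-log10` of fractional transmittance, and the Beer-Lambert law ties absorbance to pathlength and concentration. A minimal sketch follows; the function names and the molar absorptivity value are hypothetical and not part of the schema.

```python
import math


def absorbance_from_transmittance(percent_t):
    """A = -log10(T), with T given as a percentage."""
    return -math.log10(percent_t / 100)


def concentration(absorbance, molar_absorptivity, pathlength_cm):
    """Beer-Lambert law rearranged: c = A / (epsilon * l)."""
    return absorbance / (molar_absorptivity * pathlength_cm)


a = absorbance_from_transmittance(10.0)
# Hypothetical epsilon of 5000 L/(mol*cm) gives c in mol/L
c = concentration(a, molar_absorptivity=5000.0, pathlength_cm=1.0)
```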

### Plate Reader
Schema: `plate-reader/REC/2024/06/plate-reader.schema.json`

Key fields:
- `absorbance`
- `fluorescence`
- `luminescence`
- `well-location` (A1-H12 on a 96-well plate)
- `plate-identifier`
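Well locations are worth validating before they are written out. This sketch assumes a 96-well layout (rows A-H, columns 1-12) and accepts zero-padded columns such as `A01`; the helper name is hypothetical, and larger plates need a wider pattern.

```python
import re

# Assumption: 96-well plate, with an optional leading zero on columns 1-9
WELL_PATTERN = re.compile(r"([A-H])(0?[1-9]|1[0-2])")


def parse_well(location):
    """Hypothetical helper: return zero-based (row, column) indices."""
    match = WELL_PATTERN.fullmatch(location.strip().upper())
    if match is None:
        raise ValueError(f"not a 96-well location: {location!r}")
    row, column = match.groups()
    return ord(row) - ord("A"), int(column) - 1


position = parse_well("B07")  # (1, 6)
```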

### qPCR
Schema: `pcr/REC/2024/06/pcr.schema.json`

Key fields:
- `cycle-threshold-result`
- `amplification-efficiency`
- `melt-curve-datum`
- `target-DNA-description`

### Chromatography
Schema: `liquid-chromatography/REC/2023/09/liquid-chromatography.schema.json`

Key fields:
- `retention-time` (minutes)
- `peak-area`
- `peak-height`
- `peak-width`
- `chromatogram-data-cube`

## Data Patterns

### Value Datum
A single value paired with its unit:
```json
{
  "value": 1.5,
  "unit": "mL"
}
```
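A small constructor keeps this pattern uniform. The sketch below rejects NaN and infinity because standard JSON has no literal for them; the helper name and the choice to raise an error are assumptions.

```python
import json
import math


def value_datum(value, unit):
    """Hypothetical helper: build a value/unit pair that serializes to valid JSON."""
    value = float(value)
    if not math.isfinite(value):
        # Assumption: callers decide how to represent missing readings
        raise ValueError(f"non-finite value: {value}")
    return {"value": value, "unit": unit}


text = json.dumps(value_datum("1.5", "mL"))  # {"value": 1.5, "unit": "mL"}
```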

### Aggregate Datum
A collection of related values, grouped under one aggregate document:
```json
{
  "measurement-aggregate-document": {
    "measurement-document": [
      { "viable-cell-density": {"value": 2.5e6, "unit": "(cell/mL)"} },
      { "viability": {"value": 95.2, "unit": "%"} }
    ]
  }
}
```
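An aggregate like this can be flattened into rows for tabular export. A minimal sketch, assuming the key spelling above; the function name is hypothetical, and fields that are not value/unit pairs are skipped.

```python
def flatten_measurements(doc):
    """Hypothetical helper: return (index, field, value, unit) rows."""
    rows = []
    measurements = doc["measurement-aggregate-document"]["measurement-document"]
    for i, measurement in enumerate(measurements):
        for field, datum in measurement.items():
            # Keep only value datums; identifiers and nested documents are skipped
            if isinstance(datum, dict) and "value" in datum:
                rows.append((i, field, datum["value"], datum.get("unit")))
    return rows


doc = {
    "measurement-aggregate-document": {
        "measurement-document": [
            {"viable-cell-density": {"value": 2.5e6, "unit": "(cell/mL)"}},
            {"viability": {"value": 95.2, "unit": "%"}},
        ]
    }
}
rows = flatten_measurements(doc)
```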

### Data Cube
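Multi-dimensional array data. `cube-structure` describes each dimension and measure, and `data` holds the corresponding arrays in the same order: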
```json
{
  "cube-structure": {
    "dimensions": [{"@componentDatatype": "double", "concept": "elapsed time"}],
    "measures": [{"@componentDatatype": "double", "concept": "absorbance"}]
  },
  "data": {
    "dimensions": [[0, 1, 2, 3, 4]],
    "measures": [[0.1, 0.2, 0.3, 0.4, 0.5]]
  }
}
```
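In a one-dimensional cube, each measure value pairs with the dimension value at the same index, so the arrays must have equal length. This sketch builds such a cube with only the keys shown above; the helper name is hypothetical, and the schema may require further keys per component (such as a unit).

```python
def make_1d_cube(dim_concept, dim_values, measure_concept, measure_values):
    """Hypothetical helper: build a cube with one dimension and one measure."""
    if len(dim_values) != len(measure_values):
        raise ValueError("dimension and measure arrays must have equal length")
    return {
        "cube-structure": {
            # Assumption: all components are doubles, as in the example above
            "dimensions": [{"@componentDatatype": "double", "concept": dim_concept}],
            "measures": [{"@componentDatatype": "double", "concept": measure_concept}],
        },
        "data": {
            "dimensions": [list(dim_values)],
            "measures": [list(measure_values)],
        },
    }


cube = make_1d_cube("elapsed time", [0, 1, 2], "absorbance", [0.1, 0.2, 0.3])
# Read the cube back as (time, absorbance) points
points = list(zip(cube["data"]["dimensions"][0], cube["data"]["measures"][0]))
```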

## Validation

Validate ASM output against the official schema for its technique:

```python
import json
import jsonschema
from urllib.request import urlopen

# Load ASM output
with open("output.json") as f:
    asm = json.load(f)

# Get schema URL from manifest
schema_url = asm.get("$asm.manifest", {}).get("$ref")

# Validate (simplified - real validation more complex)
# Note: Full validation requires resolving $ref references
```
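Before resolving `$ref` references, it helps to know which other documents a schema depends on. This sketch walks a schema and collects the external targets, ignoring local `#/...` pointers; the function name and the toy schema with its `example.org` URL are hypothetical.

```python
def external_refs(node):
    """Hypothetical helper: return the documents a schema references via $ref."""
    refs = set()
    if isinstance(node, dict):
        ref = node.get("$ref")
        if isinstance(ref, str) and not ref.startswith("#"):
            refs.add(ref.split("#", 1)[0])  # drop the fragment, keep the document
        for value in node.values():
            refs |= external_refs(value)
    elif isinstance(node, list):
        for item in node:
            refs |= external_refs(item)
    return refs


# Hypothetical toy schema, not an ASM schema
toy_schema = {
    "allOf": [
        {"$ref": "http://example.org/core.schema#/$defs/value"},
        {"$ref": "#/$defs/local"},
    ]
}
refs = external_refs(toy_schema)
```

Each referenced document can have references of its own, so repeat the walk until no new targets appear.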

## Schema Repository

Official schemas: https://gitlab.com/allotrope-public/asm/-/tree/main/json-schemas/adm

Schema structure:
```
json-schemas/adm/
├── cell-counting/
│   └── REC/2024/09/
│       └── cell-counting.schema.json
├── spectrophotometry/
│   └── REC/2024/06/
│       └── spectrophotometry.schema.json
├── plate-reader/
│   └── REC/2024/06/
│       └── plate-reader.schema.json
└── ...
```
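The three directories shown share one pattern, so their paths can be built from the technique and release date. A minimal sketch, assuming the file is named after its technique directory; that holds for the examples above but should be verified for other techniques. The helper name is hypothetical.

```python
from pathlib import PurePosixPath


def schema_path(technique, year, month, status="REC"):
    """Hypothetical helper: repository-relative path of a technique schema."""
    # Assumption: <technique>/<status>/<YYYY>/<MM>/<technique>.schema.json
    return PurePosixPath(
        "json-schemas/adm",
        technique,
        status,
        f"{year:04d}",
        f"{month:02d}",
        f"{technique}.schema.json",
    )


path = str(schema_path("plate-reader", 2024, 6))
```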

## Common Issues

### Missing Fields
Not all instrument exports contain all ASM fields. Report completeness:
```python
def report_completeness(asm, expected_fields):
    found = set(extract_all_fields(asm))
    missing = expected_fields - found
    return len(found) / len(expected_fields) * 100
```

### Unit Variations
Instruments may write the same unit in different ways. The allotropy library normalizes these strings, for example:
- "cells/mL" → "(cell/mL)"
- "%" → "%" (unchanged)
- "nm" → "nm" (unchanged)
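A custom parser can apply the same idea with a lookup table. This sketch is not allotropy's implementation: it contains only the three mappings listed, the function name is hypothetical, and it fails on unknown units so they are reviewed instead of passed through.

```python
# Only the mappings listed above; extend per instrument
UNIT_MAP = {
    "cells/mL": "(cell/mL)",
    "%": "%",
    "nm": "nm",
}


def normalize_unit(raw):
    """Hypothetical helper: map an instrument unit string to its ASM form."""
    unit = raw.strip()
    if unit in UNIT_MAP.values():
        return unit  # already normalized
    try:
        return UNIT_MAP[unit]
    except KeyError:
        raise ValueError(f"unmapped unit: {raw!r}") from None


unit = normalize_unit(" cells/mL ")  # "(cell/mL)"
```

Matching stays case-sensitive on purpose, since case can change meaning (`mm` versus `Mm`).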

### Date Formats
ASM timestamps use ISO 8601, e.g. `2024-01-15T10:30:00Z` (the trailing `Z` denotes UTC).
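If an export records local time without an offset, the converter has to supply one. A minimal sketch, in which the input format, the UTC-5 offset, and the function name are hypothetical:

```python
from datetime import datetime, timedelta, timezone


def to_asm_timestamp(raw, utc_offset_hours, fmt="%m/%d/%Y %H:%M:%S"):
    """Hypothetical helper: convert a local timestamp to ISO 8601 in UTC."""
    # Assumption: the export has no offset, so the caller provides a fixed one
    local_tz = timezone(timedelta(hours=utc_offset_hours))
    local = datetime.strptime(raw, fmt).replace(tzinfo=local_tz)
    return local.astimezone(timezone.utc).strftime("%Y-%m-%dT%H:%M:%SZ")


stamp = to_asm_timestamp("01/15/2024 05:30:00", utc_offset_hours=-5)
# "2024-01-15T10:30:00Z"
```

A fixed offset ignores daylight saving time; when that matters, use a named zone from the standard library's `zoneinfo` module.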
