# Field Classification Guide

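This guide shows where each instrument data field belongs in an Allotrope Simple Model (ASM) document. Use it when mapping raw instrument output to the ASM structure. Field names appear here in three spellings: hyphenated (`sample-identifier`), snake_case as in allotropy's Python attributes (`sample_identifier`), and space-separated as in serialized ASM JSON keys (`sample identifier`).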

## ASM Document Hierarchy

```
<technique>-aggregate-document
├── device-system-document          # Instrument hardware info
├── data-system-document            # Software/conversion info
└── <technique>-document[]          # Per-run/sequence data
    ├── analyst                     # Who performed the analysis
    ├── measurement-aggregate-document
    │   ├── measurement-time
    │   ├── measurement-document[]  # Individual measurements
    │   │   ├── sample-document
    │   │   ├── device-control-aggregate-document
    │   │   └── [measurement fields]
    │   └── [aggregate-level metadata]
    ├── processed-data-aggregate-document
    │   └── processed-data-document[]
    │       ├── data-processing-document
    │       └── [processed results]
    └── calculated-data-aggregate-document
        └── calculated-data-document[]
```
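
The hierarchy above can be sketched as an empty skeleton to fill in. This is a minimal illustration using this section's hyphenated names; `build_asm_skeleton` is a hypothetical helper (not an allotropy function), and exact nesting may differ by technique schema.

```python
def build_asm_skeleton(technique: str, analyst: str, measurement_time: str) -> dict:
    """Hypothetical helper: return an empty tree that mirrors the hierarchy diagram."""
    return {
        f"{technique}-aggregate-document": {
            "device-system-document": {},
            "data-system-document": {},
            # Names marked [] in the diagram are lists.
            f"{technique}-document": [
                {
                    "analyst": analyst,
                    "measurement-aggregate-document": {
                        "measurement-time": measurement_time,
                        "measurement-document": [],
                    },
                    "processed-data-aggregate-document": {"processed-data-document": []},
                    "calculated-data-aggregate-document": {"calculated-data-document": []},
                }
            ],
        }
    }


# Illustrative technique name (assumption).
asm = build_asm_skeleton("cell-counting", "jsmith", "2024-01-15T10:30:00Z")
```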

## Field Classification Categories

### 1. Device/Instrument Information → `device-system-document`

Hardware and firmware details about the physical instrument.

| Field Type | ASM Field | Examples |
|------------|-----------|----------|
| Instrument name | `model-number` | "Vi-CELL BLU", "NanoDrop One" |
| Serial number | `equipment-serial-number` | "VCB-12345", "SN001234" |
| Manufacturer | `product-manufacturer` | "Beckman Coulter", "Thermo Fisher" |
| Firmware version | `firmware-version` | "v2.1.3" |
| Device ID | `device-identifier` | "Instrument_01" |
| Brand | `brand-name` | "Beckman Coulter" |

**Rule:** If the value describes the physical instrument and doesn't change between runs, it goes in `device-system-document`.

---

### 2. Software/Data System Information → `data-system-document`

Information about software used for acquisition, analysis, or conversion.

| Field Type | ASM Field | Examples |
|------------|-----------|----------|
| Software name | `software-name` | "Chromeleon", "Gen5" |
| Software version | `software-version` | "7.3.2" |
| File name | `file-name` | "experiment_001.xlsx" |
| File path | `file-identifier` | "/data/runs/2024-01-15/" |
| Database ID | `ASM-converter-name` | "allotropy v0.1.55" |

**Rule:** If the value describes software, file metadata, or data provenance, it goes in `data-system-document`.
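
Instrument and software details often share one file header, so they need to be separated. A minimal sketch, assuming the header is already parsed into a dict; the header labels and the `split_header` helper are hypothetical, while the ASM field names come from the tables above.

```python
# Hypothetical header labels mapped to ASM field names.
DEVICE_FIELDS = {
    "Model": "model-number",
    "Serial": "equipment-serial-number",
    "Firmware": "firmware-version",
}
DATA_SYSTEM_FIELDS = {
    "Software": "software-name",
    "Software Version": "software-version",
    "File": "file-name",
}


def split_header(header: dict) -> dict:
    """Hypothetical helper: route header values to the hardware or software document."""
    def pick(mapping: dict) -> dict:
        # Labels absent from the header are skipped rather than filled with defaults.
        return {asm: header[label] for label, asm in mapping.items() if label in header}

    return {
        "device-system-document": pick(DEVICE_FIELDS),
        "data-system-document": pick(DATA_SYSTEM_FIELDS),
    }


docs = split_header({"Model": "NanoDrop One", "Serial": "SN001234", "File": "experiment_001.xlsx"})
```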

---

### 3. Sample Information → `sample-document`

Metadata about the biological/chemical sample being analyzed.

| Field Type | ASM Field | Examples |
|------------|-----------|----------|
| Sample ID | `sample-identifier` | "Sample_A", "LIMS-001234" |
| Sample name | `written-name` | "CHO Cell Culture Day 5" |
| Sample type/role | `sample-role-type` | "unknown sample role", "control sample role" |
| Batch ID | `batch-identifier` | "Batch-2024-001" |
| Description | `description` | "Protein expression sample" |
| Well position | `location-identifier` | "A1", "B3" |

**Rule:** If the value identifies or describes what was measured (not how), it goes in `sample-document`.
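
One way to assemble a `sample-document` is sketched here, including translation of vendor sample types into role terms. The vendor labels (`UNK`, `CTRL`) and `build_sample_document` are hypothetical; only the two role strings from the table are used, and the technique schema may define more.

```python
from typing import Optional

# Hypothetical vendor labels mapped to the role strings shown in the table.
ROLE_TYPES = {"UNK": "unknown sample role", "CTRL": "control sample role"}


def build_sample_document(
    sample_id: str, vendor_role: Optional[str] = None, well: Optional[str] = None
) -> dict:
    """Hypothetical helper: build a sample-document, omitting fields the source lacks."""
    doc = {"sample-identifier": sample_id}
    if vendor_role is not None:
        # An unrecognized label raises KeyError instead of being guessed.
        doc["sample-role-type"] = ROLE_TYPES[vendor_role]
    if well is not None:
        doc["location-identifier"] = well
    return doc


sample = build_sample_document("Sample_A", vendor_role="CTRL", well="A1")
```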

---

### 4. Device Control Settings → `device-control-aggregate-document`

Instrument settings and parameters used during measurement.

| Field Type | ASM Field | Examples |
|------------|-----------|----------|
| Injection volume | `sample-volume-setting` | 10 µL |
| Wavelength | `detector-wavelength-setting` | 254 nm |
| Temperature | `compartment-temperature` | 37°C |
| Flow rate | `flow-rate` | 1.0 mL/min |
| Exposure time | `exposure-duration-setting` | 500 ms |
| Detector gain | `detector-gain-setting` | 1.5 |
| Illumination | `illumination-setting` | 80% |

**Rule:** If the value is a configurable instrument parameter that affects measurement, it goes in `device-control-aggregate-document`.
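
A minimal sketch of wrapping settings in the aggregate, assuming each setting arrives as a value and unit pair and that one device produced them all. `build_device_control` is a hypothetical helper.

```python
def build_device_control(settings: dict) -> dict:
    """Hypothetical helper: wrap {field: (value, unit)} pairs in the aggregate document."""
    control = {name: {"value": value, "unit": unit} for name, (value, unit) in settings.items()}
    # Assumption: a single device, so the list holds one entry.
    return {"device-control-aggregate-document": {"device-control-document": [control]}}


control_doc = build_device_control({
    "detector-wavelength-setting": (254, "nm"),
    "flow-rate": (1.0, "mL/min"),
})
```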

---

### 5. Environmental Conditions → `device-control-document` or technique-specific

Ambient or controlled environmental parameters during measurement.

| Field Type | ASM Field | Examples |
|------------|-----------|----------|
| Ambient temperature | `ambient-temperature` | 22.5°C |
| Humidity | `ambient-relative-humidity` | 45% |
| Column temperature | `compartment-temperature` | 30°C |
| Sample temperature | `sample-temperature` | 4°C |
| Electrophoresis temp | (technique-specific) | 26.4°C |

**Rule:** If the value is an environmental condition that affects measurement quality, it goes in `device-control-document`, unless the technique's schema defines a dedicated location for it.

---

### 6. Raw Measurement Data → `measurement-document`

Direct instrument readings: the "ground truth" data.

| Field Type | ASM Field | Examples |
|------------|-----------|----------|
| Absorbance | `absorbance` | 0.523 AU |
| Fluorescence | `fluorescence` | 12500 RFU |
| Cell count | `total-cell-count` | 2.5e6 cells |
| Peak area | `peak-area` | 1234.5 mAU·min |
| Retention time | `retention-time` | 5.67 min |
| Ct value | `cycle-threshold-result` | 24.5 |
| Concentration (measured) | `mass-concentration` | 1.5 mg/mL |

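**Rule:** If the value is a direct instrument reading that wasn't computed from other values in this analysis, it goes in `measurement-document`. When peak area and retention time are reported as integrated peak results, place them in the `peak-list` described in category 8 instead.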

---

### 7. Calculated/Derived Data → `calculated-data-aggregate-document`

Values computed from raw measurements.

| Field Type | ASM Field | Examples |
|------------|-----------|----------|
| Viability % | `calculated-result` | 95.2% |
| Concentration (from std curve) | `calculated-result` | 125 ng/µL |
| Ratio (260/280) | `calculated-result` | 1.89 |
| Relative quantity | `calculated-result` | 2.5x |
| % Recovery | `calculated-result` | 98.7% |
| CV% | `calculated-result` | 2.3% |

**Calculated data document structure:**
```json
{
  "calculated-data-name": "viability",
  "calculated-result": {"value": 95.2, "unit": "%"},
  "calculation-description": "viable cells / total cells * 100"
}
```

**Rule:** If the value was computed from other measurements in this analysis, it goes in `calculated-data-aggregate-document`. Include `calculation-description` when possible.
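
The viability document above could be produced as follows. This is a minimal sketch: `viability_document`, the one-decimal rounding, and the cell counts are illustrative assumptions.

```python
def viability_document(viable_cells: int, total_cells: int) -> dict:
    """Hypothetical helper: compute viability and record how it was derived."""
    if total_cells <= 0:
        raise ValueError("total_cells must be positive")
    # Assumption: report one decimal place.
    percent = round(viable_cells / total_cells * 100, 1)
    return {
        "calculated-data-name": "viability",
        "calculated-result": {"value": percent, "unit": "%"},
        "calculation-description": "viable cells / total cells * 100",
    }


# Illustrative counts chosen to reproduce the 95.2% example.
viability = viability_document(952, 1000)
```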

---

### 8. Processed/Analyzed Data → `processed-data-aggregate-document`

Results from data processing algorithms (peak integration, cell classification, etc.).

| Field Type | ASM Field | Examples |
|------------|-----------|----------|
| Peak list | `peak-list` | Integrated peak results |
| Cell size distribution | `cell-diameter-distribution` | Histogram data |
| Baseline-corrected data | (in processed-data-document) | Corrected spectra |
| Fitted curve | (in processed-data-document) | Standard curve fit |

**Associated `data-processing-document`:**
```json
{
  "cell-type-processing-method": "trypan blue exclusion",
  "cell-density-dilution-factor": {"value": 2, "unit": "(unitless)"},
  "minimum-cell-diameter-setting": {"value": 5, "unit": "µm"},
  "maximum-cell-diameter-setting": {"value": 50, "unit": "µm"}
}
```

**Rule:** If the value results from an algorithm or processing method applied to raw data, it goes in `processed-data-aggregate-document` with its processing parameters in `data-processing-document`.

---

### 9. Timing/Timestamps → Various locations

| Timestamp Type | Location | ASM Field |
|----------------|----------|-----------|
| Measurement time | `measurement-document` (or `measurement-aggregate-document` when shared by all measurements) | `measurement-time` |
| Run start time | `analysis-sequence-document` | `analysis-sequence-start-time` |
| Run end time | `analysis-sequence-document` | `analysis-sequence-end-time` |
| Data export time | `data-system-document` | (custom) |

**Rule:** Write timestamps in ISO 8601 format, e.g., `2024-01-15T10:30:00Z`.
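
A minimal sketch of normalizing a local timestamp to UTC, assuming the export has no time zone and the instrument's UTC offset is known. The input format, the offset, and `to_iso8601` are hypothetical.

```python
from datetime import datetime, timedelta, timezone


def to_iso8601(raw: str, fmt: str, utc_offset_hours: float) -> str:
    """Hypothetical helper: convert a naive local timestamp to ISO 8601 UTC."""
    tz = timezone(timedelta(hours=utc_offset_hours))
    local = datetime.strptime(raw, fmt).replace(tzinfo=tz)
    # The trailing Z is only valid after converting to UTC.
    return local.astimezone(timezone.utc).strftime("%Y-%m-%dT%H:%M:%SZ")


# Assumption: US-style date order and an instrument clock at UTC-5.
stamp = to_iso8601("01/15/2024 05:30:00", "%m/%d/%Y %H:%M:%S", -5)
print(stamp)  # 2024-01-15T10:30:00Z
```

A fixed offset ignores daylight saving time, so a named time zone is safer when runs span a clock change.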

---

### 10. Analyst/Operator Information → `<technique>-document`

| Field Type | ASM Field | Examples |
|------------|-----------|----------|
| Operator name | `analyst` | "jsmith" |
| Reviewer | (custom or extension) | "Pending" |

**Rule:** Analyst goes at the technique-document level, not in individual measurements.
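
When an export repeats the operator on every row, the value has to be lifted out of the measurements. A minimal sketch, with one technique document per run. `group_by_run` and the rows are hypothetical.

```python
from collections import defaultdict


def group_by_run(rows: list) -> list:
    """Hypothetical helper: hoist analyst from rows to technique-level documents."""
    grouped = defaultdict(list)
    analysts = {}
    for row in rows:
        analysts[row["run"]] = row["analyst"]
        # Copy everything except run and analyst into the measurement.
        grouped[row["run"]].append({k: v for k, v in row.items() if k not in ("run", "analyst")})
    return [
        {"analyst": analysts[run], "measurement-aggregate-document": {"measurement-document": items}}
        for run, items in grouped.items()
    ]


# Illustrative rows.
technique_docs = group_by_run([
    {"run": "run_1", "analyst": "jsmith", "absorbance": {"value": 0.523, "unit": "(unitless)"}},
    {"run": "run_1", "analyst": "jsmith", "absorbance": {"value": 0.611, "unit": "(unitless)"}},
])
```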

---

## Decision Tree

```
Is this field about...

THE INSTRUMENT ITSELF?
├── Hardware specs → device-system-document
└── Software/files → data-system-document

THE SAMPLE?
└── Sample ID, name, type, batch → sample-document

INSTRUMENT SETTINGS?
└── Configurable parameters → device-control-aggregate-document

ENVIRONMENTAL CONDITIONS?
└── Temp, humidity, etc. → device-control-document

A DIRECT READING?
└── Raw instrument output → measurement-document

A COMPUTED VALUE?
├── From other measurements → calculated-data-document
└── From processing algorithm → processed-data-document

TIMING?
├── When measured → measurement-document.measurement-time
└── When run started/ended → analysis-sequence-document

WHO DID IT?
└── Operator/analyst → <technique>-document.analyst
```
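
The tree can be approximated as an ordered, first-match keyword lookup for a first pass over unfamiliar column names. The keyword sets and `suggest_location` are assumptions for illustration; this heuristic is not how allotropy parsers classify fields.

```python
import re
from typing import Optional

# Hypothetical keywords per branch; the first matching rule wins.
RULES = [
    ("device-system-document", {"serial", "firmware", "manufacturer", "model"}),
    ("data-system-document", {"software", "file"}),
    ("sample-document", {"sample", "batch", "well"}),
    ("device-control-aggregate-document", {"setting", "wavelength", "gain", "flow"}),
    ("device-control-document", {"ambient", "humidity", "temperature"}),
    ("measurement-document", {"absorbance", "fluorescence", "count"}),
    ("calculated-data-document", {"ratio", "viability", "recovery"}),
    ("processed-data-document", {"distribution", "baseline", "fitted"}),
    # Checked before generic dates so that run boundaries are not taken as measurement times.
    ("analysis-sequence-document", {"start", "end"}),
    ("measurement-document.measurement-time", {"date", "timestamp"}),
    ("<technique>-document.analyst", {"operator", "analyst"}),
]


def suggest_location(label: str) -> Optional[str]:
    """Return a suggested location, or None when the label needs manual review."""
    words = set(re.findall(r"[a-z]+", label.lower()))
    for location, keywords in RULES:
        if words & keywords:
            return location
    return None


print(suggest_location("260/280 ratio"))  # calculated-data-document
```

Treat the output as a suggestion: "Sample temperature", for example, matches the sample rule first even though it is an environmental condition.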

## Common Instrument-to-ASM Mappings

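> **Note:** These mappings are derived from the [Benchling allotropy library](https://github.com/Benchling-Open-Source/allotropy/tree/main/src/allotropy/parsers). For authoritative mappings, consult the parser source code for your specific instrument, especially where a name here differs from the category tables (e.g., `column_oven_temperature` vs. `compartment-temperature`).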

### Cell Counter (Vi-CELL BLU)
*Source: `allotropy/parsers/beckman_vi_cell_blu/vi_cell_blu_structure.py`*

| Instrument Field | ASM Field |
|-----------------|-----------|
| Sample ID | `sample_identifier` |
| Analysis date/time | `measurement_time` |
| Analysis by | `analyst` |
| Viability (%) | `viability` |
| Viable (x10^6) cells/mL | `viable_cell_density` |
| Total (x10^6) cells/mL | `total_cell_density` |
| Cell count | `total_cell_count` |
| Viable cells | `viable_cell_count` |
| Average diameter (μm) | `average_total_cell_diameter` |
| Average viable diameter (μm) | `average_live_cell_diameter` |
| Average circularity | `average_total_cell_circularity` |
| Cell type | `cell_type_processing_method` (data-processing) |
| Dilution | `cell_density_dilution_factor` (data-processing) |
| Min/Max Diameter | `minimum_cell_diameter_setting`, `maximum_cell_diameter_setting` (data-processing) |
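
A subset of this table can be applied to one exported row as sketched here. `map_row` and the row values are hypothetical, and the actual allotropy parser is organized differently; the point is to keep data-processing fields and unmapped columns separate.

```python
# A subset of the mappings in the table.
FIELD_MAP = {
    "Sample ID": "sample_identifier",
    "Analysis by": "analyst",
    "Viability (%)": "viability",
    "Cell count": "total_cell_count",
    "Viable cells": "viable_cell_count",
}
DATA_PROCESSING_MAP = {
    "Cell type": "cell_type_processing_method",
    "Dilution": "cell_density_dilution_factor",
}


def map_row(row: dict) -> tuple:
    """Hypothetical helper: return (fields, processing fields, unmapped columns)."""
    fields, processing, unmapped = {}, {}, {}
    for column, value in row.items():
        if column in FIELD_MAP:
            fields[FIELD_MAP[column]] = value
        elif column in DATA_PROCESSING_MAP:
            processing[DATA_PROCESSING_MAP[column]] = value
        else:
            # Kept so that no column is silently dropped.
            unmapped[column] = value
    return fields, processing, unmapped


# Illustrative values; "Tag" is a hypothetical vendor column.
fields, processing, unmapped = map_row(
    {"Sample ID": "Sample_A", "Viability (%)": 95.2, "Dilution": 2, "Tag": "x"}
)
```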

### Spectrophotometer (NanoDrop)
| Instrument Field | ASM Field |
|-----------------|-----------|
| Sample Name | `sample_identifier` |
| A260, A280 | `absorbance` (with wavelength) |
| Concentration | `mass_concentration` |
| 260/280 ratio | `a260_a280_ratio` (calculated data) |
| Pathlength | `pathlength` |

### Plate Reader
| Instrument Field | ASM Field |
|-----------------|-----------|
| Well | `location_identifier` |
| Sample Type | `sample_role_type` |
| Absorbance/OD | `absorbance` |
| Fluorescence | `fluorescence` |
| Plate ID | `container_identifier` |

### Chromatography (HPLC)
| Instrument Field | ASM Field |
|-----------------|-----------|
| Sample ID | `sample_identifier` |
| Injection Volume | `injection_volume` |
| Retention Time | `retention_time` |
| Peak Area | `peak_area` |
| Peak Height | `peak_height` |
| Column Temp | `column_oven_temperature` |
| Flow Rate | `flow_rate` |

## Unit Handling

Only use units explicitly present in source data. If a value has no unit specified:
- Use `(unitless)` as the unit value
- Do NOT infer units based on domain knowledge
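
These two rules can be enforced in one place. A minimal sketch, assuming units appear in trailing parentheses in the column header; `unit_from_header`, `quantity`, and the values are hypothetical.

```python
import re
from typing import Optional


def unit_from_header(header: str) -> Optional[str]:
    """Hypothetical helper: read a unit from trailing parentheses, if present."""
    match = re.search(r"\(([^()]+)\)\s*$", header)
    return match.group(1) if match else None


def quantity(value: float, unit: Optional[str]) -> dict:
    """Hypothetical helper: fall back to (unitless) instead of inferring a unit."""
    return {"value": value, "unit": (unit or "").strip() or "(unitless)"}


# Illustrative values.
with_unit = quantity(95.2, unit_from_header("Viability (%)"))
without_unit = quantity(0.9, unit_from_header("Average circularity"))
```

Headers such as "Viable (x10^6) cells/mL" do state a unit but not in trailing parentheses, so they need their own handling rather than the `(unitless)` fallback.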

## Calculated Data Traceability

When creating calculated values, always link them to their source data using `data-source-aggregate-document`:

```json
{
    "calculated-data-name": "DIN",
    "calculated-result": {"value": 5.8, "unit": "(unitless)"},
    "calculated-data-identifier": "TEST_ID_147",
    "data-source-aggregate-document": {
        "data-source-document": [{
            "data-source-identifier": "TEST_ID_145",
            "data-source-feature": "sample"
        }]
    }
}
```

This declares: "DIN 5.8 was calculated from the sample at `TEST_ID_145`."

**Why this matters:**
- **Audits**: Prove a value came from specific raw data
- **Debugging**: Trace unexpected results back to their source
- **Reprocessing**: Know which inputs to re-analyze if algorithms change

**Identifier rules:**
- Assign a unique ID to every measurement, peak, region, and calculated value
- Use a consistent naming pattern (e.g., `INSTRUMENT_TYPE_TEST_ID_N`)

This enables bidirectional traversal: trace from calculated → raw, or raw → all derived values.
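
A minimal sketch of both directions, built from documents shaped like the DIN example. The `build_links` and `trace` helpers and the second document (`TEST_ID_148`) are hypothetical.

```python
from collections import defaultdict


def build_links(calculated_docs: list) -> tuple:
    """Hypothetical helper: return (upstream, downstream) adjacency maps."""
    upstream, downstream = defaultdict(list), defaultdict(list)
    for doc in calculated_docs:
        target = doc["calculated-data-identifier"]
        for src in doc["data-source-aggregate-document"]["data-source-document"]:
            upstream[target].append(src["data-source-identifier"])
            downstream[src["data-source-identifier"]].append(target)
    return upstream, downstream


def trace(start: str, links: dict) -> list:
    """Depth-first walk returning every ID reachable from start, sorted."""
    seen, stack = set(), [start]
    while stack:
        for neighbor in links.get(stack.pop(), []):
            if neighbor not in seen:
                seen.add(neighbor)
                stack.append(neighbor)
    return sorted(seen)


def doc(identifier: str, source: str) -> dict:
    """Build a stripped-down calculated document with a single source."""
    return {
        "calculated-data-identifier": identifier,
        "data-source-aggregate-document": {
            "data-source-document": [{"data-source-identifier": source}]
        },
    }


# TEST_ID_148 is a hypothetical value derived from TEST_ID_147.
upstream, downstream = build_links(
    [doc("TEST_ID_147", "TEST_ID_145"), doc("TEST_ID_148", "TEST_ID_147")]
)
print(trace("TEST_ID_148", upstream))    # ['TEST_ID_145', 'TEST_ID_147']
print(trace("TEST_ID_145", downstream))  # ['TEST_ID_147', 'TEST_ID_148']
```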

---

## Nested Document Structure (Critical)

A common mistake is "flattening" fields directly onto measurement documents when they should be wrapped in nested structures. This breaks schema compliance and loses semantic context.

### Why Nesting Matters

ASM uses nested documents for semantic grouping:

| Document | Purpose | Contains |
|----------|---------|----------|
| `sample document` | What was measured | Sample ID, locations, plate identifiers |
| `device control aggregate document` | How instrument operated | Settings, parameters, techniques |
| `custom information document` | Vendor-specific fields | Non-standard fields that don't map to ASM |

### Sample Document Fields

These fields MUST be inside `sample document`, not flattened onto the measurement:

```jsonc
// ❌ WRONG - Fields flattened on measurement
{
  "measurement identifier": "TEST_001",
  "sample identifier": "Sample_A",
  "location identifier": "A1",
  "absorbance": {"value": 0.5, "unit": "(unitless)"}
}

// ✅ CORRECT - Fields nested in sample document
{
  "measurement identifier": "TEST_001",
  "sample document": {
    "sample identifier": "Sample_A",
    "location identifier": "A1",
    "well plate identifier": "96WP001"
  },
  "absorbance": {"value": 0.5, "unit": "(unitless)"}
}
```

**Fields belonging in sample document:**
- `sample identifier` - Sample ID/name
- `written name` - Descriptive sample name
- `batch identifier` - Batch/lot number
- `sample role type` - Standard, blank, control, unknown
- `location identifier` - Well position (A1, B3, etc.)
- `well plate identifier` - Plate barcode
- `description` - Sample description
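
Flattened records can be repaired by moving the listed fields into the wrapper. A minimal sketch; `nest_sample_fields` is hypothetical, and it assumes values already inside `sample document` take precedence.

```python
SAMPLE_FIELDS = {
    "sample identifier", "written name", "batch identifier", "sample role type",
    "location identifier", "well plate identifier", "description",
}


def nest_sample_fields(measurement: dict) -> dict:
    """Hypothetical helper: return a copy with sample fields moved into sample document."""
    sample = dict(measurement.get("sample document", {}))
    result = {}
    for key, value in measurement.items():
        if key in SAMPLE_FIELDS:
            # Assumption: an already nested value wins over a flattened one.
            sample.setdefault(key, value)
        elif key != "sample document":
            result[key] = value
    if sample:
        result["sample document"] = sample
    return result


nested = nest_sample_fields({
    "measurement identifier": "TEST_001",
    "sample identifier": "Sample_A",
    "location identifier": "A1",
    "absorbance": {"value": 0.5, "unit": "(unitless)"},
})
```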

### Device Control Document Fields

Instrument settings MUST be inside `device control aggregate document`:

```jsonc
// ❌ WRONG - Device settings flattened
{
  "measurement identifier": "TEST_001",
  "device identifier": "Pod1",
  "technique": "Custom",
  "volume": {"value": 26, "unit": "μL"}
}

// ✅ CORRECT - Settings nested in device control
{
  "measurement identifier": "TEST_001",
  "device control aggregate document": {
    "device control document": [{
      "device type": "liquid handler",
      "device identifier": "Pod1"
    }]
  },
  "aspiration volume": {"value": 26, "unit": "μL"}
}
```

**Fields belonging in device control:**
- `device type` - Type of device
- `device identifier` - Device ID
- `detector wavelength setting` - Wavelength for detection
- `compartment temperature` - Temperature setting
- `sample volume setting` - Volume setting
- `flow rate` - Flow rate setting
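
Device settings need two levels of wrapping: an aggregate object holding a list of documents. A minimal sketch, assuming all flattened settings belong to one device; `nest_device_control` is hypothetical.

```python
CONTROL_FIELDS = {
    "device type", "device identifier", "detector wavelength setting",
    "compartment temperature", "sample volume setting", "flow rate",
}
AGGREGATE = "device control aggregate document"


def nest_device_control(measurement: dict) -> dict:
    """Hypothetical helper: return a copy with device settings nested in the aggregate."""
    control = {k: v for k, v in measurement.items() if k in CONTROL_FIELDS}
    result = {k: v for k, v in measurement.items() if k not in CONTROL_FIELDS}
    if control:
        existing = measurement.get(AGGREGATE, {})
        # Assumption: the flattened settings describe one additional device.
        documents = [*existing.get("device control document", []), control]
        result[AGGREGATE] = {**existing, "device control document": documents}
    return result


fixed = nest_device_control({
    "measurement identifier": "TEST_001",
    "device type": "liquid handler",
    "device identifier": "Pod1",
})
```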

### Custom Information Document

Vendor-specific fields that don't map to standard ASM terms go in `custom information document`:

```json
{
  "device control aggregate document": {
    "device control document": [{
      "device type": "liquid handler",
      "custom information document": {
        "probe": "2",
        "pod": "Pod1",
        "source labware name": "Inducer",
        "destination labware name": "GRP1"
      }
    }]
  }
}
```
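
One way to apply this is to treat anything outside a known set of standard terms as custom. A minimal sketch; the abbreviated `STANDARD_TERMS` set and `split_custom_fields` are assumptions, and a real converter would take its term list from the technique schema.

```python
# Assumption: an abbreviated set of standard device control terms.
STANDARD_TERMS = {"device type", "device identifier", "flow rate"}


def split_custom_fields(fields: dict) -> dict:
    """Hypothetical helper: move non-standard keys into custom information document."""
    document = {k: v for k, v in fields.items() if k in STANDARD_TERMS}
    custom = {k: v for k, v in fields.items() if k not in STANDARD_TERMS}
    if custom:
        document["custom information document"] = custom
    return document


device = split_custom_fields({"device type": "liquid handler", "probe": "2", "pod": "Pod1"})
```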

### Liquid Handler: Transfer Pairing

For liquid handlers, a measurement represents a complete transfer (aspirate + dispense), not separate operations:

```jsonc
// ❌ WRONG - Separate records for aspirate and dispense
[
  {"measurement identifier": "OP_001", "transfer type": "Aspirate", "volume": {"value": 26, "unit": "μL"}},
  {"measurement identifier": "OP_002", "transfer type": "Dispense", "volume": {"value": 26, "unit": "μL"}}
]

// ✅ CORRECT - Single record with source and destination
{
  "measurement identifier": "TRANSFER_001",
  "sample document": {
    "source well location identifier": "1",
    "destination well location identifier": "2",
    "source well plate identifier": "96WP001",
    "destination well plate identifier": "96WP002"
  },
  "aspiration volume": {"value": 26, "unit": "μL"},
  "transfer volume": {"value": 26, "unit": "μL"}
}
```

**Pairing logic:**
1. Match aspirate and dispense operations by probe number
2. Create one measurement per matched pair
3. Use `source_*` fields for aspirate location
4. Use `destination_*` fields for dispense location
5. Include both `aspiration volume` and `transfer volume`
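
The steps above can be sketched as a first-in, first-out queue per probe. This assumes operations are in chronological order and pair one-to-one; the input keys (`type`, `probe`, `well`, `plate`, `volume`) and `pair_transfers` are hypothetical.

```python
from collections import defaultdict, deque


def pair_transfers(operations: list) -> list:
    """Hypothetical helper: merge aspirate/dispense operations into transfer records."""
    pending = defaultdict(deque)  # probe -> aspirates waiting for a dispense
    measurements = []
    for op in operations:
        queue = pending[op["probe"]]
        if op["type"] == "Aspirate":
            queue.append(op)
            continue
        if op["type"] != "Dispense" or not queue:
            raise ValueError(f"cannot pair operation: {op}")
        source = queue.popleft()  # oldest unmatched aspirate on this probe
        measurements.append({
            "measurement identifier": f"TRANSFER_{len(measurements) + 1:03d}",
            "sample document": {
                "source well location identifier": source["well"],
                "destination well location identifier": op["well"],
                "source well plate identifier": source["plate"],
                "destination well plate identifier": op["plate"],
            },
            "aspiration volume": source["volume"],
            "transfer volume": op["volume"],
        })
    if any(pending.values()):
        raise ValueError("aspirate without a matching dispense")
    return measurements


volume = {"value": 26, "unit": "μL"}
transfers = pair_transfers([
    {"type": "Aspirate", "probe": "2", "well": "1", "plate": "96WP001", "volume": volume},
    {"type": "Dispense", "probe": "2", "well": "2", "plate": "96WP002", "volume": volume},
])
```

Multi-dispense protocols (one aspirate, several dispenses) raise an error here and would need a different pairing rule.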

### Quick Reference: Nesting Decision

```
Is this field about...

THE SAMPLE BEING MEASURED?
├── Sample ID, name, batch → sample document
├── Well position → sample document.location identifier
├── Plate barcode → sample document.well plate identifier
└── Source/destination locations → sample document (with prefixes)

INSTRUMENT SETTINGS?
├── Standard settings → device control aggregate document
└── Vendor-specific → custom information document

A MEASUREMENT VALUE?
└── Direct on measurement document (e.g., absorbance, volume)

TRANSFER OPERATION TYPE?
└── DON'T use "transfer type" - pair into single measurement
    with source/destination fields instead
```

### Validation

Use `validate_asm.py` to check for nesting issues:
```bash
python scripts/validate_asm.py output.json --reference known_good.json
```

The validator checks for:
- Fields incorrectly flattened on measurements
- Missing `sample document` wrapper
- Missing `device control aggregate document` wrapper
- Missing `custom information document` for vendor fields
- Liquid handler: separate transfer types instead of paired records
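
For intuition, a few of these checks are sketched here for a single measurement. This is not the code in `validate_asm.py`; `find_nesting_issues`, its abbreviated field sets, and its messages are assumptions.

```python
# Assumption: abbreviated field sets for illustration.
SAMPLE_KEYS = {"sample identifier", "location identifier", "well plate identifier"}
CONTROL_KEYS = {"device type", "device identifier", "flow rate"}


def find_nesting_issues(measurement: dict) -> list:
    """Hypothetical checker: list nesting problems on one measurement document."""
    issues = []
    for key in sorted(SAMPLE_KEYS & measurement.keys()):
        issues.append(f"{key}: move into sample document")
    for key in sorted(CONTROL_KEYS & measurement.keys()):
        issues.append(f"{key}: move into device control aggregate document")
    if "transfer type" in measurement:
        issues.append("transfer type: pair aspirate and dispense into one record")
    return issues


issues = find_nesting_issues({
    "measurement identifier": "TEST_001",
    "sample identifier": "Sample_A",
    "device identifier": "Pod1",
})
```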

## Sources

- [Allotrope Simple Model Introduction](https://www.allotrope.org/introduction-to-allotrope-simple-model)
- [Benchling allotropy library](https://github.com/Benchling-Open-Source/allotropy)
- [Allotrope Foundation ASM Overview](https://www.allotrope.org/asm)
