# Flattening ASM to 2D CSV

This guide covers converting hierarchical Allotrope Simple Model (ASM) JSON to flat 2D tables for LIMS import, spreadsheet analysis, or data engineering pipelines.

## Why Flatten?

ASM is semantically rich but hierarchical, while many downstream uses need flat tables:
- LIMS import (Benchling, STARLIMS, LabWare)
- Excel/CSV analysis
- Database loading
- Quick visual inspection

## Flattening Strategy

### Core Principle
Each **measurement** becomes one **row**. Metadata is repeated per row.
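
A minimal sketch of this principle, assuming the shared metadata and the measurements have already been extracted into plain dictionaries. The function name `measurements_to_rows` is hypothetical.

```python
# Hypothetical helper: assumes inputs are already flat dictionaries.
def measurements_to_rows(shared, measurements):
    """Return one row per measurement, repeating the shared metadata."""
    # Measurement fields are unpacked last, so they win on a key collision.
    return [{**shared, **measurement} for measurement in measurements]


shared = {"analyst": "jsmith", "instrument_serial_number": "VCB001"}
measurements = [{"sample_id": "Sample_A"}, {"sample_id": "Sample_B"}]
rows = measurements_to_rows(shared, measurements)
```

Repeating the metadata makes each row self-describing, so rows can be filtered or imported individually without a join.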

### What's Excluded
The flattening intentionally **omits top-level ASM metadata** such as:
- `$asm.manifest` (model version, schema URIs)
- Root-level fields outside the technique aggregate document

This keeps the output focused on experimental data. If you need to track schema versions for compliance or audit purposes, store the original ASM JSON alongside the flattened CSV, or modify the flattening script to include these fields as extra columns.
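
One way to carry the manifest into the table is sketched here. The helper name, the `asm_manifest` column name, and the placeholder manifest value are assumptions, and the sketch accepts either a string or a nested object for `$asm.manifest`.

```python
import json


# Hypothetical helper; "asm_manifest" is an assumed column name.
def add_manifest_column(rows, asm_dict, column="asm_manifest"):
    """Return copies of the rows with the manifest added as a column."""
    manifest = asm_dict.get("$asm.manifest")
    # A nested manifest cannot sit in a cell directly, so serialize it.
    if manifest is not None and not isinstance(manifest, str):
        manifest = json.dumps(manifest, sort_keys=True)
    return [{**row, column: manifest} for row in rows]


asm = {"$asm.manifest": "example-manifest-uri"}  # placeholder value
tagged = add_manifest_column([{"sample_id": "Sample_A"}], asm)
```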

### Hierarchy to Columns
```
ASM Hierarchy                    → Flat Column
─────────────────────────────────────────────────
device-system-document.
  device-identifier              → instrument_serial_number
  model-number                   → instrument_model
  
measurement-aggregate-document.
  analyst                        → analyst
  measurement-time               → measurement_datetime
  
measurement-document[].
  sample-identifier              → sample_id
  viable-cell-density.value      → viable_cell_density
  viable-cell-density.unit       → viable_cell_density_unit
  viability.value                → viability_percent
```
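
The mapping above can be written as data, with one lookup table per hierarchy level. This sketch covers the measurement level; `get_path` and `extract` are hypothetical helpers, and returning `None` for a missing field is an assumed policy.

```python
# Dotted ASM path -> flat column, taken from the mapping above.
MEASUREMENT_COLUMNS = {
    "sample-identifier": "sample_id",
    "viable-cell-density.value": "viable_cell_density",
    "viable-cell-density.unit": "viable_cell_density_unit",
    "viability.value": "viability_percent",
}


def get_path(doc, path):
    """Hypothetical helper: follow a dotted path, or return None if absent."""
    for key in path.split("."):
        if not isinstance(doc, dict) or key not in doc:
            return None  # assumed policy for missing fields
        doc = doc[key]
    return doc


def extract(doc, columns):
    """Hypothetical helper: build a flat row from a path-to-column table."""
    return {column: get_path(doc, path) for path, column in columns.items()}


measurement = {
    "sample-identifier": "Sample_A",
    "viable-cell-density": {"value": 2500000, "unit": "(cell/mL)"},
    "viability": {"value": 95.2, "unit": "%"},
}
row = extract(measurement, MEASUREMENT_COLUMNS)
```

An explicit table always yields the same columns, but it ignores any field it does not list.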

## Column Naming Convention

Use snake_case with descriptive suffixes:

| ASM Field | Flat Column |
|-----------|-------------|
| `viable-cell-density` | `viable_cell_density` |
| `.value` | `_value` (or omit if obvious) |
| `.unit` | `_unit` |
| `measurement-time` | `measurement_datetime` |
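
A small sketch of these naming rules. The function `column_name` and its `keep_value_suffix` option are hypothetical, and omitting `_value` by default is an assumption that matches the examples in this guide.

```python
# Fields that are renamed rather than converted mechanically.
RENAMES = {"measurement-time": "measurement_datetime"}


# Hypothetical helper; dropping "_value" by default is an assumption.
def column_name(field, part=None, keep_value_suffix=False):
    """Return the flat column name for an ASM field or one of its parts."""
    base = RENAMES.get(field, field.replace("-", "_"))
    if part == "unit":
        return f"{base}_unit"
    if part == "value" and keep_value_suffix:
        return f"{base}_value"
    return base


print(column_name("viable-cell-density", "value"))  # viable_cell_density
print(column_name("viable-cell-density", "unit"))   # viable_cell_density_unit
print(column_name("measurement-time"))              # measurement_datetime
```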

## Example: Cell Counting

### ASM Input (simplified)
```json
{
  "cell-counting-aggregate-document": {
    "device-system-document": {
      "device-identifier": "VCB001",
      "model-number": "Vi-CELL BLU"
    },
    "cell-counting-document": [{
      "measurement-aggregate-document": {
        "analyst": "jsmith",
        "measurement-time": "2024-01-15T10:30:00Z",
        "measurement-document": [
          {
            "sample-identifier": "Sample_A",
            "viable-cell-density": {"value": 2500000, "unit": "(cell/mL)"},
            "viability": {"value": 95.2, "unit": "%"}
          },
          {
            "sample-identifier": "Sample_B",
            "viable-cell-density": {"value": 1800000, "unit": "(cell/mL)"},
            "viability": {"value": 88.7, "unit": "%"}
          }
        ]
      }
    }]
  }
}
```

### Flattened Output
```csv
sample_id,viable_cell_density,viable_cell_density_unit,viability_percent,analyst,measurement_datetime,instrument_serial_number,instrument_model
Sample_A,2500000,(cell/mL),95.2,jsmith,2024-01-15T10:30:00Z,VCB001,Vi-CELL BLU
Sample_B,1800000,(cell/mL),88.7,jsmith,2024-01-15T10:30:00Z,VCB001,Vi-CELL BLU
```

## Example: Plate Reader

### ASM Input (simplified)
```json
{
  "plate-reader-aggregate-document": {
    "plate-reader-document": [{
      "measurement-aggregate-document": {
        "plate-identifier": "ELISA_001",
        "measurement-document": [
          {"well-location": "A1", "absorbance": {"value": 0.125, "unit": "mAU"}},
          {"well-location": "A2", "absorbance": {"value": 0.892, "unit": "mAU"}},
          {"well-location": "A3", "absorbance": {"value": 1.456, "unit": "mAU"}}
        ]
      }
    }]
  }
}
```

### Flattened Output
```csv
plate_id,well_position,absorbance,absorbance_unit
ELISA_001,A1,0.125,mAU
ELISA_001,A2,0.892,mAU
ELISA_001,A3,1.456,mAU
```
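
Here `plate-identifier` sits on the measurement aggregate document, one level above the wells, so it has to be copied down to each row. A sketch using only the standard library, assuming the simplified structure above; `plate_to_csv` is a hypothetical name.

```python
import csv
import io


# Hypothetical helper; assumes the simplified plate reader structure.
def plate_to_csv(asm_dict):
    """Return CSV text with one row per well."""
    out = io.StringIO()
    writer = csv.writer(out, lineterminator="\n")
    writer.writerow(["plate_id", "well_position", "absorbance", "absorbance_unit"])
    aggregate = asm_dict["plate-reader-aggregate-document"]
    for doc in aggregate["plate-reader-document"]:
        plate = doc["measurement-aggregate-document"]
        for well in plate["measurement-document"]:
            writer.writerow([
                plate["plate-identifier"],  # plate-level value, repeated per well
                well["well-location"],
                well["absorbance"]["value"],
                well["absorbance"]["unit"],
            ])
    return out.getvalue()


asm = {"plate-reader-aggregate-document": {"plate-reader-document": [{
    "measurement-aggregate-document": {
        "plate-identifier": "ELISA_001",
        "measurement-document": [
            {"well-location": "A1", "absorbance": {"value": 0.125, "unit": "mAU"}},
            {"well-location": "A2", "absorbance": {"value": 0.892, "unit": "mAU"}},
        ],
    }
}]}}
csv_text = plate_to_csv(asm)
```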

## Handling Data Cubes

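Data cubes (time series, spectra) hold many points per measurement, so they do not fit the one-row-per-measurement rule directly. There are three common ways to flatten them: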

### Option 1: Expand to rows
Each point becomes a row (long format), with the sample ID repeated:
```csv
sample_id,time_seconds,absorbance
Sample_A,0,0.100
Sample_A,60,0.125
Sample_A,120,0.150
```
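
A sketch of the row expansion. The cube layout (a `data` object holding parallel `dimensions` and `measures` arrays, with one of each) is an assumption to check against your files, and `cube_to_long` is a hypothetical name.

```python
# Hypothetical helper; assumes one dimension (time) and one measure.
def cube_to_long(sample_id, cube):
    """Return one row per point in the cube."""
    times = cube["data"]["dimensions"][0]
    values = cube["data"]["measures"][0]
    # zip() would silently truncate mismatched arrays, so check first.
    if len(times) != len(values):
        raise ValueError("dimension and measure lengths differ")
    return [
        {"sample_id": sample_id, "time_seconds": t, "absorbance": v}
        for t, v in zip(times, values)
    ]


# Assumed cube layout.
cube = {"data": {"dimensions": [[0, 60, 120]], "measures": [[0.100, 0.125, 0.150]]}}
long_rows = cube_to_long("Sample_A", cube)
```

The column set stays fixed even when samples have different time points.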

### Option 2: Wide format
Each point becomes a column, keeping one row per sample:
```csv
sample_id,abs_0s,abs_60s,abs_120s
Sample_A,0.100,0.125,0.150
```
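
A sketch of the wide layout, assuming the times (in seconds) and values have been pulled out as two parallel lists. The name `series_to_wide` is hypothetical; the `abs_<time>s` pattern follows the header above.

```python
# Hypothetical helper; assumes parallel lists of times (s) and values.
def series_to_wide(sample_id, times, values):
    """Return a single row with one column per time point."""
    if len(times) != len(values):
        raise ValueError("times and values lengths differ")
    row = {"sample_id": sample_id}
    for t, v in zip(times, values):
        # ":g" renders 60.0 as "60" but keeps only 6 significant digits.
        column = f"abs_{t:g}s"
        if column in row:
            raise ValueError(f"duplicate column {column}")
        row[column] = v
    return row


wide_row = series_to_wide("Sample_A", [0, 60, 120], [0.100, 0.125, 0.150])
```

This layout suits runs where every sample shares the same time points; otherwise the table fills with empty cells.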

### Option 3: JSON array in cell
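Store the series as a JSON array in one quoted cell, provided the target system can parse it. The array holds only the values, so record the time points separately if you need them: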
```csv
sample_id,absorbance_timeseries
Sample_A,"[0.100,0.125,0.150]"
```
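
A sketch of writing and reading such a cell with the standard library. The variable names are illustrative assumptions; the point is that the `csv` module quotes the cell because it contains commas.

```python
import csv
import io
import json

values = [0.100, 0.125, 0.150]  # illustrative series

# Write: serialize the list, and let the csv module handle the quoting.
out = io.StringIO()
writer = csv.writer(out, lineterminator="\n")
writer.writerow(["sample_id", "absorbance_timeseries"])
writer.writerow(["Sample_A", json.dumps(values, separators=(",", ":"))])
csv_text = out.getvalue()

# Read: parse the CSV first, then decode the JSON inside the cell.
record = next(csv.DictReader(io.StringIO(csv_text)))
restored = json.loads(record["absorbance_timeseries"])
```

Serializing floats drops trailing zeros (`0.100` is written as `0.1`), so format the numbers as text yourself if the displayed precision matters.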

## Standard Column Sets by Technique

### Cell Counting
```
sample_id, viable_cell_density, viable_cell_density_unit, total_cell_count,
viability_percent, average_cell_diameter, average_cell_diameter_unit,
analyst, measurement_datetime, instrument_serial_number
```

### Spectrophotometry
```
sample_id, wavelength_nm, absorbance, pathlength_cm, concentration,
concentration_unit, a260_a280_ratio, a260_a230_ratio,
analyst, measurement_datetime, instrument_serial_number
```

### Plate Reader / ELISA
```
plate_id, well_position, sample_type, sample_id, absorbance, absorbance_unit,
concentration, concentration_unit, dilution_factor, cv_percent,
analyst, measurement_datetime, instrument_serial_number
```

### qPCR
```
sample_id, target_name, well_position, ct_value, ct_mean, ct_sd,
quantity, quantity_unit, amplification_efficiency,
analyst, measurement_datetime, instrument_serial_number
```
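
Flattened rows can be conformed to one of these sets so that every export has the same header. A sketch using the cell counting set; `conform` is a hypothetical helper, and filling missing columns with an empty string is an assumed policy.

```python
CELL_COUNTING_COLUMNS = [
    "sample_id", "viable_cell_density", "viable_cell_density_unit",
    "total_cell_count", "viability_percent", "average_cell_diameter",
    "average_cell_diameter_unit", "analyst", "measurement_datetime",
    "instrument_serial_number",
]


# Hypothetical helper; "" for missing columns is an assumed policy.
def conform(rows, columns, missing=""):
    """Return (rows restricted to the column set, names of dropped columns)."""
    dropped = sorted({key for row in rows for key in row} - set(columns))
    conformed = [{col: row.get(col, missing) for col in columns} for row in rows]
    return conformed, dropped


rows = [{"sample_id": "Sample_A", "instrument_model": "Vi-CELL BLU"}]
conformed, dropped = conform(rows, CELL_COUNTING_COLUMNS)
print(dropped)  # ['instrument_model']
```

Returning the dropped names keeps fields outside the standard set from disappearing unnoticed.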

## Python Implementation

```python
import json
import pandas as pd

def flatten_asm(asm_dict, technique="cell-counting"):
    """
    Flatten ASM JSON to pandas DataFrame.
    
    Args:
        asm_dict: Parsed ASM JSON
        technique: ASM technique type
        
    Returns:
        pandas DataFrame with one row per measurement
    """
    rows = []
    
    # Get aggregate document
    agg_key = f"{technique}-aggregate-document"
    agg_doc = asm_dict.get(agg_key, {})
    
    # Extract device info
    device = agg_doc.get("device-system-document", {})
    device_info = {
        "instrument_serial_number": device.get("device-identifier"),
        "instrument_model": device.get("model-number")
    }
    
    # Get technique documents
    doc_key = f"{technique}-document"
    for doc in agg_doc.get(doc_key, []):
        meas_agg = doc.get("measurement-aggregate-document", {})
        
        # Extract common metadata
        common = {
            "analyst": meas_agg.get("analyst"),
            "measurement_datetime": meas_agg.get("measurement-time"),
            **device_info
        }
        
        # Extract each measurement
        for meas in meas_agg.get("measurement-document", []):
            row = {**common}
            
            # Flatten measurement fields
            for key, value in meas.items():
                if isinstance(value, dict) and "value" in value:
                    # Value datum pattern
                    col = key.replace("-", "_")
                    row[col] = value["value"]
                    if "unit" in value:
                        row[f"{col}_unit"] = value["unit"]
                else:
                    row[key.replace("-", "_")] = value
            
            rows.append(row)
    
    return pd.DataFrame(rows)

# Usage
with open("asm_output.json") as f:
    asm = json.load(f)

df = flatten_asm(asm, "cell-counting")
df.to_csv("flattened_output.csv", index=False)
```

## LIMS Import Considerations

When importing flattened data into a LIMS:
- Match column names to your LIMS schema field names
- Use ISO 8601 format for timestamps (e.g. `2024-01-15T10:30:00Z`)
- Ensure sample IDs match existing LIMS sample identifiers
- Check whether your LIMS expects units in separate columns or embedded in values
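
The first three checks can be scripted as a pre-import step. This is a sketch, not tied to any LIMS API: `prepare_for_lims`, the target field names, and the set of known IDs are all hypothetical.

```python
from datetime import datetime


# Hypothetical helper; not based on any specific LIMS API.
def prepare_for_lims(rows, column_map, known_ids):
    """Return (renamed rows, list of problems found)."""
    prepared, problems = [], []
    for number, row in enumerate(rows, start=1):
        if row.get("sample_id") not in known_ids:
            problems.append(f"row {number}: unknown sample_id")
        # Python versions before 3.11 reject a trailing "Z", so convert it.
        stamp = str(row.get("measurement_datetime")).replace("Z", "+00:00")
        try:
            datetime.fromisoformat(stamp)
        except ValueError:
            problems.append(f"row {number}: invalid timestamp")
        # Columns without a mapping keep their original name.
        prepared.append({column_map.get(k, k): v for k, v in row.items()})
    return prepared, problems


column_map = {"sample_id": "Sample Name"}  # hypothetical LIMS field name
rows = [
    {"sample_id": "Sample_A", "measurement_datetime": "2024-01-15T10:30:00Z"},
    {"sample_id": "Sample_X", "measurement_datetime": "15/01/2024"},
]
prepared, problems = prepare_for_lims(rows, column_map, {"Sample_A", "Sample_B"})
```

Collecting every problem instead of stopping at the first one lets you fix a file in a single pass.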
