# Supported Instruments

## What Can This Skill Convert?

**Any instrument data that maps to an Allotrope schema can be converted.** The skill uses a tiered parsing approach:

1. **Native allotropy parsers** (listed below) - Highest fidelity, validated against vendor-specific formats
2. **Flexible fallback parser** - Handles any tabular data (CSV, Excel, TXT) by mapping columns to ASM fields
3. **PDF extraction** - Extracts tables from PDFs, then applies flexible parsing
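
The three tiers above amount to a routing decision. This is a minimal sketch of that decision, assuming the vendor is already known or `None`. The `choose_steps` helper, the step labels, and the two-entry vendor set are hypothetical and are not part of the skill or of allotropy.

```python
from pathlib import Path

# Assumption: a small illustrative subset of the vendors with native parsers.
NATIVE_VENDORS = {"BECKMAN_VI_CELL_BLU", "BECKMAN_VI_CELL_XR"}
TABULAR_EXTENSIONS = {".csv", ".xls", ".xlsx", ".txt"}


def choose_steps(path, vendor=None):
    """Hypothetical helper: return the parsing steps to run, in order."""
    ext = Path(path).suffix.lower()
    if ext == ".pdf":
        # Tier 3: extract tables first, then reuse the flexible parser.
        return ["pdf_extract", "flexible"]
    if vendor in NATIVE_VENDORS:
        # Tier 1: prefer the highest-fidelity option when it is available.
        return ["native"]
    if ext in TABULAR_EXTENSIONS:
        # Tier 2: generic column mapping for tabular files.
        return ["flexible"]
    raise ValueError(f"No parsing tier for extension {ext!r}")


print(choose_steps("run.csv", "BECKMAN_VI_CELL_BLU"))  # ['native']
print(choose_steps("report.pdf"))  # ['pdf_extract', 'flexible']
```

The PDF branch comes first because none of the native parsers listed in this file accept `.pdf` input.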

If your instrument isn't listed below, the skill can still convert it as long as your data contains recognizable measurement fields (sample IDs, values, units, timestamps, etc.) that map to an ASM technique schema.
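
One plausible way to recognize such fields is to match column headers against lists of aliases. In this sketch the alias table, the `map_columns` helper, and the sample export are all assumptions. The field names (`sample_id`, `value`, and so on) are placeholders rather than actual ASM terms.

```python
import csv
import io

# Assumption: placeholder field names and illustrative header aliases.
FIELD_ALIASES = {
    "sample_id": {"sample id", "sample", "sample name"},
    "value": {"value", "result"},
    "unit": {"unit", "units"},
    "timestamp": {"timestamp", "date", "time"},
}


def map_columns(headers):
    """Hypothetical helper: map each field to the first header that matches it."""
    mapping = {}
    for header in headers:
        key = header.strip().lower()
        for field, aliases in FIELD_ALIASES.items():
            if key in aliases and field not in mapping:
                mapping[field] = header
    return mapping


# Made-up export; "Operator" has no alias, so it is left unmapped.
export = "Sample Name,Result,Units,Operator\nS1,1.5,mg/mL,AB\n"
reader = csv.DictReader(io.StringIO(export))
mapping = map_columns(reader.fieldnames)
records = [{field: row[col] for field, col in mapping.items()} for row in reader]
print(records)  # [{'sample_id': 'S1', 'value': '1.5', 'unit': 'mg/mL'}]
```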

---

## Instruments with Native Allotropy Parsers

The following instruments have optimized parsers in the allotropy library with their Vendor enum values.

## Cell Counting

| Instrument | Vendor Enum | File Types |
|------------|-------------|------------|
| Beckman Coulter Vi-CELL BLU | `BECKMAN_VI_CELL_BLU` | .csv |
| Beckman Coulter Vi-CELL XR | `BECKMAN_VI_CELL_XR` | .txt, .xls, .xlsx |
| ChemoMetec NucleoView NC-200 | `CHEMOMETEC_NUCLEOVIEW` | .xlsx |
| ChemoMetec NC-View | `CHEMOMETEC_NC_VIEW` | .xlsx |
| Revvity Matrix | `REVVITY_MATRIX` | .csv |

## Spectrophotometry (UV-Vis)

| Instrument | Vendor Enum | File Types |
|------------|-------------|------------|
| Thermo Fisher NanoDrop One | `THERMO_FISHER_NANODROP_ONE` | .csv, .xlsx |
| Thermo Fisher NanoDrop Eight | `THERMO_FISHER_NANODROP_EIGHT` | .tsv, .txt |
| Thermo Fisher NanoDrop 8000 | `THERMO_FISHER_NANODROP_8000` | .csv |
| Unchained Labs Lunatic | `UNCHAINED_LABS_LUNATIC` | .csv, .xlsx |
| Thermo Fisher Genesys 30 | `THERMO_FISHER_GENESYS30` | .csv |

## Plate Readers (Multi-mode, Absorbance, Fluorescence)

| Instrument | Vendor Enum | File Types |
|------------|-------------|------------|
| Molecular Devices SoftMax Pro | `MOLDEV_SOFTMAX_PRO` | .txt |
| PerkinElmer EnVision | `PERKIN_ELMER_ENVISION` | .csv |
| Agilent Gen5 (BioTek) | `AGILENT_GEN5` | .xlsx |
| Agilent Gen5 Image | `AGILENT_GEN5_IMAGE` | .xlsx |
| BMG MARS (CLARIOstar) | `BMG_MARS` | .csv, .txt |
| BMG LabTech Smart Control | `BMG_LABTECH_SMART_CONTROL` | .csv |
| Thermo SkanIt | `THERMO_SKANIT` | .xlsx |
| Revvity Kaleido | `REVVITY_KALEIDO` | .csv |
| Tecan Magellan | `TECAN_MAGELLAN` | .xlsx |

## ELISA / Immunoassay

| Instrument | Vendor Enum | File Types |
|------------|-------------|------------|
| Molecular Devices SoftMax Pro | `MOLDEV_SOFTMAX_PRO` | .txt |
| MSD Discovery Workbench | `MSD_WORKBENCH` | .txt |
| MSD Methodical Mind | `METHODICAL_MIND` | .xlsx |
| BMG MARS | `BMG_MARS` | .csv, .txt |

## qPCR / PCR

| Instrument | Vendor Enum | File Types |
|------------|-------------|------------|
| Applied Biosystems QuantStudio | `APPBIO_QUANTSTUDIO` | .xlsx |
| Applied Biosystems QuantStudio Design & Analysis | `APPBIO_QUANTSTUDIO_DESIGNANALYSIS` | .xlsx, .csv |
| Bio-Rad CFX Maestro | `BIORAD_CFX_MAESTRO` | .csv, .xlsx |
| Roche LightCycler | `ROCHE_LIGHTCYCLER` | .txt |

## Chromatography (HPLC, LC)

| Instrument | Vendor Enum | File Types |
|------------|-------------|------------|
| Waters Empower | `WATERS_EMPOWER` | .xml |
| Thermo Fisher Chromeleon | `THERMO_FISHER_CHROMELEON` | .xml |
| Agilent ChemStation | `AGILENT_CHEMSTATION` | .csv |

## Electrophoresis

| Instrument | Vendor Enum | File Types |
|------------|-------------|------------|
| Agilent TapeStation | `AGILENT_TAPESTATION` | .csv |
| PerkinElmer LabChip | `PERKIN_ELMER_LABCHIP` | .csv |

## Flow Cytometry

| Instrument | Vendor Enum | File Types |
|------------|-------------|------------|
| BD Biosciences FACSDiva | `BD_BIOSCIENCES_FACSDIVA` | .xml |
| FlowJo | `FLOWJO` | .wsp |

## Solution Analysis / Liquid Handling

| Instrument | Vendor Enum | File Types |
|------------|-------------|------------|
| Roche Cedex BioHT | `ROCHE_CEDEX_BIOHT` | .xlsx |
| Beckman Coulter Biomek | `BECKMAN_COULTER_BIOMEK` | .csv |

## Auto-Detection Patterns

The skill attempts to identify the instrument type from the file contents using these patterns:

### Vi-CELL BLU
- Column headers: "Sample ID", "Viable cells (x10^6 cells/mL)", "Viability (%)"
- File structure: CSV with a fixed column order

### Vi-CELL XR
- Column headers: "Sample", "Total cells/ml", "Viable cells/ml"
- Multiple export formats supported (.txt, .xls, .xlsx)

### NanoDrop
- Column headers: "Sample Name", "Nucleic Acid Conc.", "A260", "A280"
- 260/280 and 260/230 ratio columns
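
The Vi-CELL BLU, Vi-CELL XR, and NanoDrop patterns are all sets of column headers, so they can be checked with a subset test. The headers in this sketch come from the lists above. The `detect_instrument` helper and its rule (every listed header must be present, matched exactly) are assumptions, and the skill's own matching may be looser.

```python
# Column headers copied from the patterns listed in this section.
SIGNATURES = {
    "Vi-CELL BLU": {"Sample ID", "Viable cells (x10^6 cells/mL)", "Viability (%)"},
    "Vi-CELL XR": {"Sample", "Total cells/ml", "Viable cells/ml"},
    "NanoDrop": {"Sample Name", "Nucleic Acid Conc.", "A260", "A280"},
}


def detect_instrument(headers):
    """Hypothetical helper: return the first signature fully present in headers."""
    present = {header.strip() for header in headers}
    for name, required in SIGNATURES.items():
        # Assumption: extra columns are allowed, missing ones are not.
        if required <= present:
            return name
    return None


headers = ["Sample Name", "Nucleic Acid Conc.", "A260", "A280", "260/280"]
print(detect_instrument(headers))  # NanoDrop
```

A "NanoDrop" match alone does not distinguish the One, Eight, and 8000 models, which have separate `Vendor` values.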

### Plate Readers (General)
- Well identifiers (A1-H12 pattern)
- "Plate", "Well", "Sample" columns
- Block-based structure with metadata headers
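
The well-identifier pattern can be written as a regular expression covering rows A to H and columns 1 to 12. This is a minimal sketch: the `is_well_column` helper is hypothetical, and accepting zero-padded IDs such as `A01` is an assumption.

```python
import re

# Rows A-H, columns 1-12. Assumption: an optional leading zero (A01) is allowed.
WELL_ID = re.compile(r"[A-H](?:0?[1-9]|1[0-2])")


def is_well_column(values):
    """Hypothetical helper: True if every non-blank value is a 96-well ID."""
    cleaned = [value.strip() for value in values if value.strip()]
    return bool(cleaned) and all(WELL_ID.fullmatch(value) for value in cleaned)


print(is_well_column(["A1", "B07", "H12"]))  # True
print(is_well_column(["A1", "I3"]))  # False
```

Larger plates need wider ranges; a 384-well plate runs from A1 to P24.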

### ELISA
- Standard curve data with concentrations
- OD/absorbance readings
- Sample/blank/standard classification
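
These three ELISA cues can be combined into a single check. The sketch assumes the rows are already parsed into dictionaries. The keys (`type`, `od`, `concentration`), the `looks_like_elisa` helper, the two-level minimum for a standard curve, and the example values are all hypothetical.

```python
def looks_like_elisa(rows):
    """Hypothetical helper: test for the three ELISA cues."""
    roles = {row["type"].lower() for row in rows}
    has_roles = {"sample", "blank", "standard"} <= roles

    # Every row needs an OD/absorbance reading.
    has_od = all(row.get("od") is not None for row in rows)

    # Assumption: a standard curve has at least two distinct concentrations.
    levels = {
        row.get("concentration") for row in rows if row["type"].lower() == "standard"
    } - {None}

    return has_roles and has_od and len(levels) >= 2


# Made-up rows for illustration only.
rows = [
    {"type": "Blank", "od": 0.05},
    {"type": "Standard", "od": 0.40, "concentration": 10.0},
    {"type": "Standard", "od": 1.60, "concentration": 100.0},
    {"type": "Sample", "od": 0.90},
]
print(looks_like_elisa(rows))  # True
```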

## Using Vendor Enums

```python
from allotropy.parser_factory import Vendor
from allotropy.to_allotrope import allotrope_from_file

# List all supported vendors
for v in Vendor:
    print(f"{v.name}: {v.value}")

# Convert a Vi-CELL BLU export to ASM using its native parser
asm = allotrope_from_file("data.csv", Vendor.BECKMAN_VI_CELL_BLU)
```
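
When the vendor name arrives as a string (for example, copied from the tables in this file), it can be resolved through the standard `Enum.__members__` mapping. So that this sketch runs without allotropy installed, it defines a two-member stand-in `Vendor` with placeholder values. The `resolve_vendor` helper is hypothetical.

```python
from enum import Enum


# Assumption: stand-in for allotropy.parser_factory.Vendor; values are placeholders.
class Vendor(Enum):
    BECKMAN_VI_CELL_BLU = "BECKMAN_VI_CELL_BLU"
    BECKMAN_VI_CELL_XR = "BECKMAN_VI_CELL_XR"


def resolve_vendor(name):
    """Hypothetical helper: return the matching member, or None if it is absent."""
    return Vendor.__members__.get(name.strip().upper())


print(resolve_vendor("beckman_vi_cell_blu") is Vendor.BECKMAN_VI_CELL_BLU)  # True
print(resolve_vendor("NOT_A_VENDOR"))  # None
```

Returning `None` instead of raising lets the caller drop to the flexible fallback parser when no enum member matches.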

## Checking Supported Status

```python
from allotropy.parser_factory import get_parser

# Check if a vendor/file combo is supported
try:
    parser = get_parser(Vendor.BECKMAN_VI_CELL_BLU)
    print("Supported!")
except Exception as e:
    print(f"Not supported: {e}")
```
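
That check passes only a vendor, so it says nothing about a particular file. A minimal sketch of a file-type check follows, using three rows copied from the tables in this file. The `FILE_TYPES` dictionary and `accepts_file` helper are hypothetical and are not allotropy APIs.

```python
from pathlib import Path

# Assumption: a hand-copied subset of the "File Types" columns in this document.
FILE_TYPES = {
    "BECKMAN_VI_CELL_BLU": {".csv"},
    "BECKMAN_VI_CELL_XR": {".txt", ".xls", ".xlsx"},
    "MOLDEV_SOFTMAX_PRO": {".txt"},
}


def accepts_file(vendor_name, path):
    """Hypothetical helper: True if the extension is listed for this vendor."""
    return Path(path).suffix.lower() in FILE_TYPES.get(vendor_name, set())


print(accepts_file("BECKMAN_VI_CELL_BLU", "data.csv"))  # True
print(accepts_file("BECKMAN_VI_CELL_BLU", "data.xlsx"))  # False
```

A matching extension does not guarantee a successful conversion, because the file contents must still follow the vendor's export layout.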
