---
name: nextflow-development
description: Run nf-core bioinformatics pipelines (rnaseq, sarek, atacseq) on sequencing data. Use when analyzing RNA-seq, WGS/WES, or ATAC-seq data, either local FASTQs or public datasets from GEO/SRA. Triggers on nf-core, Nextflow, FASTQ analysis, variant calling, gene expression, differential expression, GEO reanalysis, GSE/GSM/SRR accessions, or samplesheet creation.
---

# nf-core Pipeline Deployment

Run nf-core bioinformatics pipelines on local or public sequencing data.

**Target users:** Bench scientists and researchers without specialized bioinformatics training who need to run large-scale omics analyses such as differential expression, variant calling, or chromatin accessibility analysis.

## Workflow Checklist

```
- [ ] Step 0: Acquire data (if from GEO/SRA)
- [ ] Step 1: Environment check (MUST pass)
- [ ] Step 2: Select pipeline (confirm with user)
- [ ] Step 3: Run test profile (MUST pass)
- [ ] Step 4: Create samplesheet
- [ ] Step 5: Configure & run (confirm genome with user)
- [ ] Step 6: Verify outputs
```

---

## Step 0: Acquire Data (GEO/SRA Only)

**Skip this step if the user already has local FASTQ files.**

For public datasets, fetch from GEO/SRA first. See [references/geo-sra-acquisition.md](references/geo-sra-acquisition.md) for the full workflow.

**Quick start:**

```bash
# 1. Get study info
python scripts/sra_geo_fetch.py info GSE110004

# 2. Download (interactive mode)
python scripts/sra_geo_fetch.py download GSE110004 -o ./fastq -i

# 3. Generate samplesheet
python scripts/sra_geo_fetch.py samplesheet GSE110004 --fastq-dir ./fastq -o samplesheet.csv
```
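
An interrupted download can leave damaged files that only fail deep inside a pipeline run. A minimal integrity check is sketched here, assuming gzipped FASTQs sit directly in the output directory and use four-line records; `check_fastqs` is a hypothetical helper, not one of the bundled scripts.

```bash
# Hypothetical helper: report corrupt or truncated gzipped FASTQ files.
# Assumes *.fastq.gz / *.fq.gz files directly inside the given directory.
check_fastqs() {
    local dir="$1" rc=0 found=0 f lines
    for f in "$dir"/*.fastq.gz "$dir"/*.fq.gz; do
        [ -e "$f" ] || continue            # skip a glob that matched nothing
        found=1
        if ! gzip -t "$f" 2>/dev/null; then
            echo "CORRUPT $f"              # gzip stream is damaged
            rc=1
            continue
        fi
        lines=$(gzip -dc "$f" | wc -l)
        if [ $((lines % 4)) -ne 0 ]; then
            echo "TRUNCATED $f"            # last record is incomplete
            rc=1
        fi
    done
    if [ "$found" -eq 0 ]; then
        echo "NO FASTQ FILES in $dir"
        rc=1
    fi
    return "$rc"
}
```

Run `check_fastqs ./fastq` before generating the samplesheet; no output and exit code 0 means every file passed both checks.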

**DECISION POINT:** After fetching study info and before downloading, confirm with the user:
- Which sample subset to download (if multiple data types)
- Suggested genome and pipeline

Then continue to Step 1.

---

## Step 1: Environment Check

**Run this before any pipeline. Pipelines will fail if the environment check does not pass.**

```bash
python scripts/check_environment.py
```

All critical checks must pass. If any fail, give the user the matching fix:

### Docker issues

| Problem | Fix |
|---------|-----|
| Not installed | Install from https://docs.docker.com/get-docker/ |
| Permission denied | `sudo usermod -aG docker $USER`, then log out and back in |
| Daemon not running | `sudo systemctl start docker` |

### Nextflow issues

| Problem | Fix |
|---------|-----|
| Not installed | `curl -s https://get.nextflow.io \| bash && mv nextflow ~/bin/` |
| Version < 23.04 | `nextflow self-update` |

### Java issues

| Problem | Fix |
|---------|-----|
| Not installed / < 11 | `sudo apt install openjdk-11-jdk` |

**Do not proceed until all checks pass.** For HPC/Singularity, see [references/troubleshooting.md](references/troubleshooting.md).
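
The Nextflow version threshold can also be checked by hand. This is a minimal sketch, assuming `sort -V` is available and that the first `X.Y.Z` token printed by `nextflow -version` is the release number; `version_ge` is a hypothetical helper.

```bash
# Hypothetical helper: succeed when version $1 is at least version $2.
# sort -V orders versions numerically, so the minimum must sort first.
version_ge() {
    [ "$(printf '%s\n%s\n' "$1" "$2" | sort -V | head -n 1)" = "$2" ]
}

if command -v nextflow >/dev/null 2>&1; then
    # Assumption: the first X.Y.Z token in the banner is the release number.
    nf_version=$(nextflow -version | grep -oE '[0-9]+\.[0-9]+\.[0-9]+' | head -n 1)
    if version_ge "$nf_version" 23.04; then
        echo "Nextflow $nf_version meets the minimum"
    else
        echo "Nextflow $nf_version is too old; run: nextflow self-update"
    fi
fi
```

A plain string comparison would rank `9.1` above `23.04`, which is why the sketch sorts by version instead.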

---

## Step 2: Select Pipeline

**DECISION POINT: Confirm with user before proceeding.**

| Data Type | Pipeline | Version | Goal |
|-----------|----------|---------|------|
| RNA-seq | `rnaseq` | 3.22.2 | Gene expression |
| WGS/WES | `sarek` | 3.7.1 | Variant calling |
| ATAC-seq | `atacseq` | 2.1.2 | Chromatin accessibility |

Auto-detect from data:
```bash
python scripts/detect_data_type.py /path/to/data
```
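
The test run and the real run should use the same pinned release. One way to avoid mismatched `-r` values is a small lookup built from the pipeline table; `pipeline_version` is a hypothetical helper name.

```bash
# Hypothetical helper: print the pinned release for a supported pipeline.
pipeline_version() {
    case "$1" in
        rnaseq)  echo "3.22.2" ;;
        sarek)   echo "3.7.1" ;;
        atacseq) echo "2.1.2" ;;
        *)       echo "Unsupported pipeline: $1" >&2; return 1 ;;
    esac
}
```

It can then fill in the revision, for example `-r "$(pipeline_version rnaseq)"`.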

For pipeline-specific details:
- [references/pipelines/rnaseq.md](references/pipelines/rnaseq.md)
- [references/pipelines/sarek.md](references/pipelines/sarek.md)
- [references/pipelines/atacseq.md](references/pipelines/atacseq.md)

---

## Step 3: Run Test Profile

**Validates the environment on a small dataset. MUST pass before running real data.**

```bash
nextflow run nf-core/<pipeline> -r <version> -profile test,docker --outdir test_output
```

| Pipeline | Command |
|----------|---------|
| rnaseq | `nextflow run nf-core/rnaseq -r 3.22.2 -profile test,docker --outdir test_rnaseq` |
| sarek | `nextflow run nf-core/sarek -r 3.7.1 -profile test,docker --outdir test_sarek` |
| atacseq | `nextflow run nf-core/atacseq -r 2.1.2 -profile test,docker --outdir test_atacseq` |

Verify:
```bash
ls test_output/multiqc/multiqc_report.html
grep "Pipeline completed successfully" .nextflow.log
```
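
Both checks can be folded into a single pass/fail result. This sketch assumes the run was launched from the current directory, so `.nextflow.log` belongs to it; `verify_run` is a hypothetical helper.

```bash
# Hypothetical helper: require a MultiQC report and the success message.
# Usage: verify_run <outdir> [logfile]
verify_run() {
    local outdir="$1" log="${2:-.nextflow.log}" report
    # Search recursively so nested report directories are found too.
    report=$(find "$outdir" -name 'multiqc_report.html' 2>/dev/null | head -n 1)
    if [ -z "$report" ]; then
        echo "FAIL: no MultiQC report under $outdir"
        return 1
    fi
    if ! grep -q "Pipeline completed successfully" "$log" 2>/dev/null; then
        echo "FAIL: success message missing from $log"
        return 1
    fi
    echo "OK: $report"
}
```

For example, `verify_run test_rnaseq` after the rnaseq test, or `verify_run results` after a real run.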

If the test fails, see [references/troubleshooting.md](references/troubleshooting.md).

---

## Step 4: Create Samplesheet

### Generate automatically

```bash
python scripts/generate_samplesheet.py /path/to/data <pipeline> -o samplesheet.csv
```

The script:
- Discovers FASTQ/BAM/CRAM files
- Pairs R1/R2 reads
- Infers sample metadata
- Validates before writing
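
To illustrate the pairing step, here is a simplified sketch for rnaseq. It is not the script's actual logic: it assumes files are named `<sample>_R1.fq.gz` and `<sample>_R2.fq.gz`, and `make_rnaseq_sheet` is a hypothetical helper.

```bash
# Hypothetical helper: print an rnaseq samplesheet for one directory.
# Assumes <sample>_R1.fq.gz / <sample>_R2.fq.gz naming.
make_rnaseq_sheet() {
    local dir r1 r2 sample
    dir=$(cd "$1" && pwd) || return 1      # make paths absolute
    echo "sample,fastq_1,fastq_2,strandedness"
    for r1 in "$dir"/*_R1.fq.gz; do
        [ -e "$r1" ] || continue           # skip a glob that matched nothing
        sample=$(basename "$r1" _R1.fq.gz)
        r2="${r1%_R1.fq.gz}_R2.fq.gz"      # derive the mate's file name
        [ -e "$r2" ] || r2=""              # no mate: leave fastq_2 empty
        echo "$sample,$r1,$r2,auto"
    done
}
```

An empty `fastq_2` marks a sample as single-end, so review those rows to confirm a mate file was not simply misnamed.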

**For sarek:** The script prompts for tumor/normal status (`status` column: 1 = tumor, 0 = normal) if it cannot detect it automatically.

### Validate existing samplesheet

```bash
python scripts/generate_samplesheet.py --validate samplesheet.csv <pipeline>
```

### Samplesheet formats

**rnaseq:**
```csv
sample,fastq_1,fastq_2,strandedness
SAMPLE1,/abs/path/R1.fq.gz,/abs/path/R2.fq.gz,auto
```

**sarek:**
```csv
patient,sample,lane,fastq_1,fastq_2,status
patient1,tumor,L001,/abs/path/tumor_R1.fq.gz,/abs/path/tumor_R2.fq.gz,1
patient1,normal,L001,/abs/path/normal_R1.fq.gz,/abs/path/normal_R2.fq.gz,0
```

**atacseq:**
```csv
sample,fastq_1,fastq_2,replicate
CONTROL,/abs/path/ctrl_R1.fq.gz,/abs/path/ctrl_R2.fq.gz,1
```
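
All three formats list absolute FASTQ paths, but in different column positions. A quick spot check can select the columns by header name instead. This is a minimal sketch, assuming local files and a plain CSV with no quoted commas; `check_sheet_paths` is a hypothetical helper.

```bash
# Hypothetical helper: flag relative or missing fastq_1/fastq_2 paths.
# Assumes local paths and no quoted commas in the CSV.
check_sheet_paths() {
    awk -F, '
        { sub(/\r$/, "") }                 # tolerate CRLF line endings
        NR == 1 { for (i = 1; i <= NF; i++) if ($i ~ /^fastq_[12]$/) col[i] = 1; next }
        { for (i in col) if ($i != "") print $i }
    ' "$1" | (
        rc=0
        while IFS= read -r fq; do
            case "$fq" in
                /*) ;;                     # absolute path: check it exists
                *)  echo "NOT ABSOLUTE $fq"; rc=1; continue ;;
            esac
            [ -f "$fq" ] || { echo "MISSING $fq"; rc=1; }
        done
        exit "$rc"
    )
}
```

Run `check_sheet_paths samplesheet.csv` alongside the `--validate` option after any manual edit.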

---

## Step 5: Configure & Run

### 5a. Check genome availability

```bash
python scripts/manage_genomes.py check <genome>
# If not installed:
python scripts/manage_genomes.py download <genome>
```

Common genomes: GRCh38 (human), GRCh37 (legacy), GRCm39 (mouse), R64-1-1 (yeast), BDGP6 (fly)

### 5b. Decision points

**DECISION POINT: Confirm with user:**

1. **Genome:** Which reference to use
2. **Pipeline-specific options:**
   - **rnaseq:** aligner (star_salmon recommended, hisat2 for low memory)
   - **sarek:** tools (haplotypecaller for germline, mutect2 for somatic)
   - **atacseq:** read_length (50, 75, 100, or 150)

### 5c. Run pipeline

```bash
nextflow run nf-core/<pipeline> \
    -r <version> \
    -profile docker \
    --input samplesheet.csv \
    --outdir results \
    --genome <genome> \
    -resume
```

**Key flags:**
- `-r`: Pin version
- `-profile docker`: Use Docker (or `singularity` for HPC)
- `--genome`: iGenomes key
- `-resume`: Continue from checkpoint
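
The choices confirmed in 5b can be recorded in a file and passed with Nextflow's `-params-file` option, which keeps reruns consistent. A minimal sketch for rnaseq, assuming a human dataset; the file name `params.yaml` and the chosen values are illustrative.

```bash
# Illustrative values: each key matches a --double-dash pipeline parameter.
cat > params.yaml <<'EOF'
input: samplesheet.csv
outdir: results
genome: GRCh38
aligner: star_salmon
EOF

# Nextflow options (-r, -profile, -resume) stay on the command line:
# nextflow run nf-core/rnaseq -r 3.22.2 -profile docker -params-file params.yaml -resume
```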

**Resource limits (if needed):**
```bash
--max_cpus 8 --max_memory '32.GB' --max_time '24.h'
```
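
The same caps can be written with Nextflow's `resourceLimits` directive and loaded with `-c`. A minimal sketch, assuming Nextflow 24.04 or later; the file name `limits.config` is illustrative.

```bash
# Illustrative file name; caps every task at 8 CPUs, 32 GB, and 24 hours.
cat > limits.config <<'EOF'
process {
    resourceLimits = [ cpus: 8, memory: 32.GB, time: 24.h ]
}
EOF

# Add the config to the usual run command:
# nextflow run nf-core/<pipeline> -r <version> -profile docker -c limits.config \
#     --input samplesheet.csv --outdir results --genome <genome> -resume
```

A task that requests more than a limit is reduced to that limit, so set the values to what the machine or queue actually provides.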

---

## Step 6: Verify Outputs

### Check completion

```bash
ls results/multiqc/multiqc_report.html
grep "Pipeline completed successfully" .nextflow.log
```

### Key outputs by pipeline

**rnaseq:**
- `results/star_salmon/salmon.merged.gene_counts.tsv` - Gene counts
- `results/star_salmon/salmon.merged.gene_tpm.tsv` - TPM values
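
Summing counts per sample is a quick way to spot a failed or mislabeled library. This sketch assumes the counts table has a header row, two identifier columns (gene ID and gene name), and one column per sample; `library_sizes` is a hypothetical helper.

```bash
# Hypothetical helper: print total counts per sample, rounded to integers.
# Assumes columns 1-2 are identifiers and columns 3+ are samples.
library_sizes() {
    awk -F'\t' '
        NR == 1 { n = NF; for (i = 3; i <= n; i++) name[i] = $i; next }
        { for (i = 3; i <= n; i++) total[i] += $i }
        END { for (i = 3; i <= n; i++) printf "%s\t%.0f\n", name[i], total[i] }
    ' "$1"
}
```

Run `library_sizes results/star_salmon/salmon.merged.gene_counts.tsv` and compare any unusually low total against the MultiQC report.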

**sarek:**
- `results/variant_calling/*/` - VCF files
- `results/preprocessing/recalibrated/` - BAM files

**atacseq:**
- `results/macs2/narrowPeak/` - Peak calls
- `results/bwa/mergedLibrary/bigwig/` - Coverage tracks

---

## Quick Reference

For common exit codes and fixes, see [references/troubleshooting.md](references/troubleshooting.md).

### Resume failed run

```bash
nextflow run nf-core/<pipeline> -resume
```
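
Resuming depends on the task cache and the work directory from the earlier run. A minimal pre-check, assuming the default locations (`.nextflow/cache` and `work/` in the launch directory); `can_resume` is a hypothetical helper.

```bash
# Hypothetical helper: succeed only if both resume inputs still exist.
# Assumes default cache and work directory locations.
can_resume() {
    local dir="${1:-.}"
    [ -d "$dir/.nextflow/cache" ] && [ -d "$dir/work" ]
}
```

If `can_resume` fails, expect tasks to run again from scratch. `nextflow log` lists earlier runs when a specific one needs to be passed to `-resume`.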

---

## References

- [references/geo-sra-acquisition.md](references/geo-sra-acquisition.md) - Downloading public GEO/SRA data
- [references/troubleshooting.md](references/troubleshooting.md) - Common issues and fixes
- [references/installation.md](references/installation.md) - Environment setup
- [references/pipelines/rnaseq.md](references/pipelines/rnaseq.md) - RNA-seq pipeline details
- [references/pipelines/sarek.md](references/pipelines/sarek.md) - Variant calling details
- [references/pipelines/atacseq.md](references/pipelines/atacseq.md) - ATAC-seq details

---

## Disclaimer

This skill is provided as a prototype example demonstrating how to integrate nf-core bioinformatics pipelines into Claude Code for automated analysis workflows. The current implementation supports three pipelines (rnaseq, sarek, and atacseq), serving as a foundation that enables the community to expand support to the full set of nf-core pipelines.

It is intended for educational and research purposes and should not be considered production-ready without appropriate validation for your specific use case. Users are responsible for ensuring their computing environment meets pipeline requirements and for verifying analysis results.

Anthropic does not guarantee the accuracy of bioinformatics outputs, and users should follow standard practices for validating computational analyses. This integration is not officially endorsed by or affiliated with the nf-core community.

## Attribution

When publishing results, cite the appropriate pipeline. Citations are available in each nf-core repository's CITATIONS.md file (e.g., https://github.com/nf-core/rnaseq/blob/3.22.2/CITATIONS.md).

## Licenses

- **nf-core pipelines:** MIT License (https://nf-co.re/about)
- **Nextflow:** Apache License, Version 2.0 (https://www.nextflow.io/about-us.html)
- **NCBI SRA Toolkit:** Public Domain (https://github.com/ncbi/sra-tools/blob/master/LICENSE)
