# GEO/SRA Data Acquisition

Download raw sequencing data from NCBI GEO/SRA and prepare it for nf-core pipelines.

**Use this when:** Reanalyzing published datasets, validating findings, or comparing results against public cohorts.

## Table of Contents

- [Workflow Overview](#workflow-overview)
- [Instructions for Claude](#instructions-for-claude)
- [Step 1: Fetch Study Information](#step-1-fetch-study-information)
- [Step 2: Review Sample Groups](#step-2-review-sample-groups)
- [Step 3: Download FASTQ Files](#step-3-download-fastq-files)
- [Step 4: Generate Samplesheet](#step-4-generate-samplesheet)
- [Step 5: Run nf-core Pipeline](#step-5-run-nf-core-pipeline)
- [Supported Pipelines](#supported-pipelines)
- [Supported Organisms](#supported-organisms)
- [Complete Example](#complete-example)
- [Troubleshooting](#troubleshooting)
- [Requirements](#requirements)

---

## Workflow Overview

Example: "Find differentially expressed genes in GSE309891 (drug-treated vs control)"

```
┌─────────────────────────────────────────────────────────────────┐
│                    GEO/SRA DATA ACQUISITION                     │
└─────────────────────────────────────────────────────────────────┘
                              │
                              ▼
                 ┌────────────────────────┐
                 │   Fetch study info     │
                 │   • Query NCBI/SRA     │
                 │   • Get metadata       │
                 │   • Detect organism    │
                 │   • Identify data type │
                 └────────────────────────┘
                              │
                              ▼
                 ┌────────────────────────┐
                 │   Present summary      │
                 │   • Organism: Human    │
                 │   • Genome: GRCh38     │
                 │   • Type: RNA-Seq      │
                 │   • Pipeline: rnaseq   │
                 │   • Samples: 12        │
                 │     (6 treated,        │
                 │      6 control)        │
                 │   • Size: ~24 GB       │
                 └────────────────────────┘
                              │
                              ▼
                    ┌─────────────────┐
                    │  USER CONFIRMS  │◄──── Decision point
                    │  genome/pipeline│
                    └─────────────────┘
                              │
                              ▼
                 ┌────────────────────────┐
                 │   Select samples       │
                 │   • Group by condition │
                 │   • Show treated/ctrl  │
                 └────────────────────────┘
                              │
                              ▼
                    ┌─────────────────┐
                    │  USER SELECTS   │◄──── Decision point
                    │  sample subset  │
                    └─────────────────┘
                              │
                              ▼
                 ┌────────────────────────┐
                 │   Download FASTQs      │
                 │   • 24 files (R1+R2)   │
                 │   • Parallel transfers │
                 │   • Auto-resume        │
                 └────────────────────────┘
                              │
                              ▼
                 ┌────────────────────────┐
                 │   Generate samplesheet │
                 │   • Map SRR to files   │
                 │   • Pair R1/R2         │
                 │   • Assign conditions  │
                 └────────────────────────┘
                              │
                              ▼
┌─────────────────────────────────────────────────────────────────┐
│                    NF-CORE PIPELINE EXECUTION                   │
│              (Continue with Step 1 of main workflow)            │
└─────────────────────────────────────────────────────────────────┘
```

---

## Instructions for Claude

When assisting users with GEO/SRA data acquisition:

1. **Always fetch study info first** to show the user what data is available
2. **Ask for confirmation before downloading** by presenting the sample groups and sizes, then using AskUserQuestion to ask which subset to download
3. **Suggest an appropriate genome and pipeline** based on the organism and data type
4. **Return to the main SKILL.md workflow** once data preparation is complete

Example confirmation question:
```
Question: "Which sample group would you like to download?"
Options:
  - "RNA-Seq:PAIRED (42 samples, ~87 GB)"
  - "RNA-Seq:SINGLE (7 samples, ~4.5 GB)"
  - "All samples (49 samples, ~92 GB)"
```

---

## Step 1: Fetch Study Information

Get metadata about a GEO study before downloading.

```bash
python scripts/sra_geo_fetch.py info <GEO_ID>
```

**Example:**
```bash
python scripts/sra_geo_fetch.py info GSE110004
```

**Output includes:**
- Study title and summary
- Organism (with auto-suggested genome)
- Number of samples and runs
- Data types (RNA-Seq, ATAC-seq, etc.)
- Estimated download size
- Suggested nf-core pipeline

**Save info to JSON:**
```bash
python scripts/sra_geo_fetch.py info GSE110004 -o study_info.json
```
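
When comparing several candidate studies, the `info` call can be looped so that each study gets its own JSON file. This is a minimal sketch: `is_gse` and `fetch_info` are hypothetical helpers, and it assumes `info` expects a GEO series ID (`GSE` plus digits), as in every example here.

```bash
# Hypothetical helper: succeed only for GEO series IDs (GSE followed by digits)
is_gse() {
    printf '%s\n' "$1" | grep -Eq '^GSE[0-9]+$'
}

# Hypothetical helper: write <GEO_ID>.json for each valid ID, skip the rest
fetch_info() {
    for id in "$@"; do
        if is_gse "$id"; then
            python scripts/sra_geo_fetch.py info "$id" -o "${id}.json"
        else
            echo "Skipping $id: not a GSE accession" >&2
        fi
    done
}
```

For example, `fetch_info GSE110004 GSE309891` would write `GSE110004.json` and `GSE309891.json`.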

---

## Step 2: Review Sample Groups

View sample groups organized by data type and library layout (paired-end or single-end). This is useful for studies that mix data types or layouts.

```bash
python scripts/sra_geo_fetch.py groups <GEO_ID>
```

**Example output:**
```
Sample Group          Count Layout     GSM Range                    Est. Size
--------------------------------------------------------------------------------
RNA-Seq                  42 PAIRED     GSM2879618...(42 samples)      87.4 GB
RNA-Seq                   7 SINGLE     GSM2976181-GSM2976187           4.5 GB
--------------------------------------------------------------------------------
TOTAL                    49                                           91.9 GB

Available groups for --subset option:
  1. "RNA-Seq:PAIRED" - 42 samples (~87.4 GB)
  2. "RNA-Seq:SINGLE" - 7 samples (~4.5 GB)
```

**List individual runs:**
```bash
python scripts/sra_geo_fetch.py list <GEO_ID>

# Filter by data type and layout
python scripts/sra_geo_fetch.py list GSE110004 --filter "RNA-Seq:PAIRED"
```
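
The `TYPE:LAYOUT` group keys can be reproduced from any run table, which helps when cross-checking counts and sizes. The sketch below is not the script's implementation: `group_runs` is a hypothetical helper, and it assumes a tab-separated file with a header row and the columns run, library strategy, layout, and FASTQ sizes in bytes (semicolon-separated when a run has several files).

```bash
# Hypothetical helper: print "TYPE:LAYOUT <tab> runs <tab> size" per group
# Assumed columns: 1=run, 2=strategy, 3=layout, 4=bytes[;bytes]
group_runs() {
    awk -F'\t' 'NR > 1 {
        key = $2 ":" $3
        count[key]++
        # Paired runs list one size per file, so sum all of them
        n = split($4, sizes, ";")
        for (i = 1; i <= n; i++) bytes[key] += sizes[i]
    }
    END {
        for (key in count)
            printf "%s\t%d\t%.1f GB\n", key, count[key], bytes[key] / 1e9
    }' "$1" | sort
}
```

This counts runs, so the totals can exceed the sample counts when a sample was sequenced in more than one run.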

**DECISION POINT:** Review the sample groups. If the study has more than one group, decide which subset to download.
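
The estimated group size can also be compared against free disk space before committing to a subset. A minimal sketch, where `has_space_gb` is a hypothetical helper and the 20% margin is an arbitrary assumption:

```bash
# Hypothetical helper: succeed if DIR has room for NEED_GB plus a 20% margin
has_space_gb() {
    dir=$1
    need_gb=$2
    mkdir -p "$dir"
    # df -Pk reports available space in 1024-byte blocks in column 4
    df -Pk "$dir" | awk -v need="$need_gb" \
        'NR == 2 { exit !($4 * 1024 / 1e9 >= need * 1.2) }'
}
```

For the paired-end group above, `has_space_gb ./fastq 87.4` checks the download only; the pipeline's work directory needs additional space.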

---

## Step 3: Download FASTQ Files

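Download FASTQ files from ENA. This is usually faster than SRA because ENA serves ready-made gzipped FASTQ files, so no SRA-to-FASTQ conversion is needed.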

```bash
python scripts/sra_geo_fetch.py download <GEO_ID> -o <OUTPUT_DIR>
```

**Options:**
- `-o, --output`: Output directory (required)
- `-i, --interactive`: Interactively select the sample group to download
- `-s, --subset`: Filter by data type and layout (e.g., "RNA-Seq:PAIRED")
- `-p, --parallel`: Number of parallel downloads (default: 4)
- `-t, --timeout`: Download timeout in seconds (default: 600)
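
To inspect or fetch a single run by hand, its ENA directory can be derived from the run accession. This sketch assumes ENA's usual `vol1/fastq` layout (first six characters, then a zero-padded subdirectory for accessions longer than nine characters); `ena_fastq_dir` is a hypothetical helper, and the script may resolve URLs differently.

```bash
# Hypothetical helper: print the assumed ENA FASTQ directory for a run accession
ena_fastq_dir() {
    acc=$1
    prefix=$(printf '%s\n' "$acc" | cut -c1-6)
    # Characters after the ninth form the subdirectory, padded to three digits
    case ${#acc} in
        9)  sub="" ;;
        10) sub="00$(printf '%s\n' "$acc" | cut -c10)/" ;;
        11) sub="0$(printf '%s\n' "$acc" | cut -c10-11)/" ;;
        12) sub="$(printf '%s\n' "$acc" | cut -c10-12)/" ;;
        *)  echo "Unexpected accession length: $acc" >&2; return 1 ;;
    esac
    echo "ftp://ftp.sra.ebi.ac.uk/vol1/fastq/${prefix}/${sub}${acc}"
}

ena_fastq_dir SRR6357070
# ftp://ftp.sra.ebi.ac.uk/vol1/fastq/SRR635/000/SRR6357070
```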

### Interactive Mode (Recommended)

Use the `-i` flag to select samples interactively when the study has more than one sample group:

```bash
python scripts/sra_geo_fetch.py download GSE110004 -o ./fastq -i
```

**Interactive output:**
```
============================================================
  SELECT SAMPLE GROUP TO DOWNLOAD
============================================================

  [1] RNA-Seq (paired)
      Samples: 42
      GSM: GSM2879618...(42 samples)
      Size: ~87.4 GB

  [2] RNA-Seq (single)
      Samples: 7
      GSM: GSM2976181-GSM2976187
      Size: ~4.5 GB

  [0] Download ALL (49 samples)
------------------------------------------------------------

Enter selection (0-2):
```

### Direct Subset Selection

Alternatively, specify the subset directly:

```bash
# Download only RNA-Seq paired-end data
python scripts/sra_geo_fetch.py download GSE110004 -o ./fastq \
    --subset "RNA-Seq:PAIRED" --parallel 6
```

**Note:** Downloads automatically skip existing files. Resume interrupted downloads by re-running the command.

---

## Step 4: Generate Samplesheet

Create a samplesheet compatible with nf-core pipelines.

```bash
python scripts/sra_geo_fetch.py samplesheet <GEO_ID> \
    --fastq-dir <FASTQ_DIR> \
    -o samplesheet.csv
```

**Options:**
- `-f, --fastq-dir`: Directory containing downloaded FASTQ files (required)
- `-o, --output`: Output samplesheet path (default: samplesheet.csv)
- `-p, --pipeline`: Target pipeline (auto-detected if not specified)

**Example:**
```bash
python scripts/sra_geo_fetch.py samplesheet GSE110004 \
    --fastq-dir ./fastq \
    -o samplesheet.csv
```

**Output:** The script will:
1. Create a samplesheet in the format required by the target pipeline
2. Display the suggested genome reference
3. Show the suggested nf-core command
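
The R1/R2 pairing step can be sketched for nf-core/rnaseq as follows. This is an illustration rather than the script's logic: `make_rnaseq_samplesheet` is a hypothetical helper that assumes ENA-style names (`<run>_1.fastq.gz`, `<run>_2.fastq.gz`, or `<run>.fastq.gz` for single-end) and a pipeline version that accepts `auto` strandedness.

```bash
# Hypothetical helper: print an rnaseq-style samplesheet for the FASTQs in DIR
make_rnaseq_samplesheet() {
    dir=$(cd "$1" && pwd)   # use absolute paths in the samplesheet
    echo "sample,fastq_1,fastq_2,strandedness"
    for f in "$dir"/*.fastq.gz; do
        [ -e "$f" ] || continue
        base=${f%.fastq.gz}
        case $base in
            *_2) ;;   # emitted together with the matching _1 file
            *_1)
                stem=${base%_1}
                if [ -e "${stem}_2.fastq.gz" ]; then
                    echo "$(basename "$stem"),$f,${stem}_2.fastq.gz,auto"
                else
                    echo "Missing mate for $f" >&2
                fi ;;
            *)
                # Single-end only if no paired files exist for the same run
                if [ ! -e "${base}_1.fastq.gz" ]; then
                    echo "$(basename "$base"),$f,,auto"
                fi ;;
        esac
    done
}
```

This uses the run accession as the sample name. nf-core/rnaseq concatenates rows that share a `sample` value, so runs from the same biological sample should be given the same name.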

---

## Step 5: Run nf-core Pipeline

After generating the samplesheet, the script provides a suggested command.

**Example output:**
```
Suggested command:
   nextflow run nf-core/rnaseq \
       --input samplesheet.csv \
       --outdir results \
       --genome R64-1-1 \
       -profile docker
```

**DECISION POINT:** Review and confirm:
1. Is the suggested pipeline correct?
2. Is the genome reference correct for your organism?
3. Do you need additional pipeline options?

Then return to the main SKILL.md workflow (Step 1: Environment Check) to proceed with pipeline execution.
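
Before launching, it can save a failed run to confirm that every FASTQ listed in the samplesheet exists. A minimal sketch, assuming unquoted CSV with local paths in columns 2 and 3 (the rnaseq layout; other pipelines such as sarek order columns differently). `check_samplesheet` is a hypothetical helper.

```bash
# Hypothetical helper: report FASTQ paths in the samplesheet that do not exist
check_samplesheet() {
    # Skip the header, take the two FASTQ columns, one path per line
    missing=$(tail -n +2 "$1" | cut -d, -f2,3 | tr ',' '\n' | tr -d '\r' |
        while read -r path; do
            # An empty fastq_2 is expected for single-end rows
            [ -z "$path" ] || [ -f "$path" ] || echo "$path"
        done)
    if [ -n "$missing" ]; then
        printf 'Missing FASTQ files:\n%s\n' "$missing" >&2
        return 1
    fi
}
```

Chaining it as `check_samplesheet samplesheet.csv && nextflow run ...` starts the pipeline only when all inputs are present.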

---

## Supported Pipelines

The skill suggests a pipeline based on the library strategy. Pipelines marked with ★ are fully supported with configs, samplesheet generation, and documentation. The others are suggested only and require manual setup following the nf-core documentation.

| Library Strategy | Suggested Pipeline | Support |
|------------------|--------------------|---------|
| RNA-Seq          | nf-core/rnaseq     | ★ Full  |
| ATAC-seq         | nf-core/atacseq    | ★ Full  |
| WGS/WXS          | nf-core/sarek      | ★ Full  |
| ChIP-seq         | nf-core/chipseq    | Manual  |
| Bisulfite-Seq    | nf-core/methylseq  | Manual  |
| miRNA-Seq        | nf-core/smrnaseq   | Manual  |
| Amplicon         | nf-core/ampliseq   | Manual  |
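
The table amounts to a lookup from library strategy to pipeline. As a sketch (the helper name `suggest_pipeline` and the case-insensitive matching are assumptions, not the script's code):

```bash
# Hypothetical helper: map a library strategy to the pipeline in the table
suggest_pipeline() {
    # Lowercase first so that spellings such as ChIP-Seq and ChIP-seq both match
    case $(printf '%s\n' "$1" | tr '[:upper:]' '[:lower:]') in
        rna-seq)       echo "nf-core/rnaseq" ;;
        atac-seq)      echo "nf-core/atacseq" ;;
        wgs|wxs)       echo "nf-core/sarek" ;;
        chip-seq)      echo "nf-core/chipseq" ;;
        bisulfite-seq) echo "nf-core/methylseq" ;;
        mirna-seq)     echo "nf-core/smrnaseq" ;;
        amplicon)      echo "nf-core/ampliseq" ;;
        *)             echo "No suggestion for: $1" >&2; return 1 ;;
    esac
}

suggest_pipeline WXS   # nf-core/sarek
```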

---

## Supported Organisms

Common organisms with auto-suggested genomes:

| Organism | Genome | Notes |
|----------|--------|-------|
| Homo sapiens | GRCh38 | Human reference |
| Mus musculus | GRCm39 | Mouse reference |
| Saccharomyces cerevisiae | R64-1-1 | Yeast S288C |
| Drosophila melanogaster | BDGP6 | Fruit fly |
| Caenorhabditis elegans | WBcel235 | C. elegans |
| Danio rerio | GRCz11 | Zebrafish |
| Arabidopsis thaliana | TAIR10 | Arabidopsis |
| Rattus norvegicus | Rnor_6.0 | Rat |

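See `scripts/config/genomes.yaml` for the full list. Before passing a key to `--genome`, confirm it is available with `python scripts/manage_genomes.py list`.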
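
For quick scripting, the organisms in the table can be mapped to genome keys directly. This sketch covers only the rows listed here and assumes exact scientific names; `suggest_genome` is a hypothetical helper, not part of the skill.

```bash
# Hypothetical helper: map a scientific name to the genome key in the table
suggest_genome() {
    case $1 in
        "Homo sapiens")             echo "GRCh38" ;;
        "Mus musculus")             echo "GRCm39" ;;
        "Saccharomyces cerevisiae") echo "R64-1-1" ;;
        "Drosophila melanogaster")  echo "BDGP6" ;;
        "Caenorhabditis elegans")   echo "WBcel235" ;;
        "Danio rerio")              echo "GRCz11" ;;
        "Arabidopsis thaliana")     echo "TAIR10" ;;
        "Rattus norvegicus")        echo "Rnor_6.0" ;;
        # Unknown organism: fail so the caller supplies --fasta/--gtf instead
        *) echo "No genome mapping for: $1" >&2; return 1 ;;
    esac
}

suggest_genome "Saccharomyces cerevisiae"   # R64-1-1
```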

---

## Complete Example

Reanalyze GSE110004 (yeast RNA-seq):

```bash
# 1. Get study info and sample groups
python scripts/sra_geo_fetch.py info GSE110004

# 2. Download with interactive selection
python scripts/sra_geo_fetch.py download GSE110004 -o ./fastq -i
# Select option [1] for RNA-Seq paired-end samples

# 3. Generate samplesheet
python scripts/sra_geo_fetch.py samplesheet GSE110004 \
    --fastq-dir ./fastq \
    -o samplesheet.csv

# 4. Run nf-core/rnaseq (continue with main SKILL.md workflow)
nextflow run nf-core/rnaseq \
    --input samplesheet.csv \
    --outdir results \
    --genome R64-1-1 \
    -profile docker
```

### Alternative: Non-interactive Download

```bash
# Review sample groups first
python scripts/sra_geo_fetch.py groups GSE110004

# Download specific subset directly
python scripts/sra_geo_fetch.py download GSE110004 \
    --subset "RNA-Seq:PAIRED" \
    -o ./fastq \
    --parallel 4
```

---

## Troubleshooting

### ENA Download Fails
If ENA downloads fail, fetch the data directly from SRA with `sra-tools`:

```bash
# Create SRA tools environment
conda create -n sra_tools -c bioconda sra-tools

# Download with prefetch + fasterq-dump
conda run -n sra_tools prefetch SRR6357070
conda run -n sra_tools fasterq-dump SRR6357070 -O ./fastq
```
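
When several runs fail, the same commands can be looped. A minimal sketch that assumes the `sra_tools` environment exists; `sra_fallback` is a hypothetical helper.

```bash
# Hypothetical helper: sra_fallback OUTPUT_DIR RUN [RUN...]
sra_fallback() {
    out=$1
    shift
    mkdir -p "$out"
    for run in "$@"; do
        # Fetch, convert, then compress; stop at the first failing step for this run
        if conda run -n sra_tools prefetch "$run" &&
            conda run -n sra_tools fasterq-dump "$run" -O "$out" &&
            gzip "$out/$run"*.fastq; then
            echo "Done: $run"
        else
            echo "Failed: $run" >&2
        fi
    done
}
```

A failed run is reported without stopping the loop, so one bad accession does not block the rest.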

### No SRA Runs Found
Some GEO datasets only have processed data, not raw sequencing reads. Check:
```bash
python scripts/sra_geo_fetch.py info <GEO_ID>
```
If the output shows `Runs: 0`, the dataset may not have raw data in SRA.
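
In a script, this check can gate the download. The sketch assumes the `info` output contains a `Runs: <N>` line; `has_raw_runs` is a hypothetical helper.

```bash
# Hypothetical helper: succeed if the study reports at least one run
# Assumption: the info output includes a line such as "Runs: 49"
has_raw_runs() {
    python scripts/sra_geo_fetch.py info "$1" | grep -Eq 'Runs:[[:space:]]*[1-9]'
}
```

For example, `has_raw_runs GSE110004 && python scripts/sra_geo_fetch.py download GSE110004 -o ./fastq -i` downloads only when runs are reported.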

### SuperSeries Support
GEO SuperSeries (series that group multiple SubSeries) are handled automatically. The tool will:
1. Detect that the GEO ID is a SuperSeries
2. Find the linked BioProject accession
3. Fetch all SRA runs from the BioProject

Example: GSE110004 is a SuperSeries that links to BioProject PRJNA432544.
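
To cross-check the run count independently, the BioProject can be queried through the ENA Portal API's `filereport` endpoint. Using ENA here is a choice for illustration and may not be how the tool fetches runs; `ena_run_report_url` and `count_project_runs` are hypothetical helpers, and `curl` is assumed to be installed.

```bash
# Hypothetical helper: build a filereport URL listing the runs of a BioProject
ena_run_report_url() {
    fields="run_accession,library_strategy,library_layout,fastq_bytes"
    echo "https://www.ebi.ac.uk/ena/portal/api/filereport?accession=$1&result=read_run&fields=${fields}&format=tsv"
}

# Hypothetical helper: count data rows, skipping the TSV header
count_project_runs() {
    curl -fsS "$(ena_run_report_url "$1")" | tail -n +2 | wc -l | tr -d ' '
}
```

Comparing `count_project_runs PRJNA432544` with the run count from `info GSE110004` shows whether both sources see the same set of runs.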

### Genome Not Recognized
If the organism is not in the genome mapping, specify the genome manually:
```bash
# Check available iGenomes
python scripts/manage_genomes.py list

# Or provide custom reference files to nf-core
nextflow run nf-core/rnaseq --fasta /path/to/genome.fa --gtf /path/to/genes.gtf
```

---

## Requirements

- Python 3.8+
- `requests` library (optional but recommended)
- `pyyaml` library (optional, for genome config)
- Network access to NCBI and ENA

Install optional dependencies:
```bash
pip install requests pyyaml
```
