# Installation

## Contents
- [Quick install](#quick-install)
- [Docker setup](#docker-setup)
- [Singularity setup (HPC)](#singularity-setup-hpc)
- [nf-core tools (optional)](#nf-core-tools-optional)
- [Verify installation](#verify-installation)
- [Common issues](#common-issues)

## Quick install

```bash
# Nextflow
curl -s https://get.nextflow.io | bash
mv nextflow ~/bin/
export PATH="$HOME/bin:$PATH"

# Verify
nextflow -version
java -version  # Requires 11+
```
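To check the Java version from a script, here is a minimal sketch. It assumes `java -version` prints a line like `openjdk version "17.0.9"`. The helper `java_major` is hypothetical, and the minimum is Java 11.

```bash
# Hypothetical helper: read `java -version` output on stdin, print the major version
java_major() {
  # Assumption: the version appears as a quoted string after the word "version"
  v=$(sed -n 's/.*version "\([^"]*\)".*/\1/p' | head -n 1)
  v=${v#1.}               # Legacy scheme: 1.8.0_292 becomes 8.0_292
  echo "${v%%[!0-9]*}"    # Keep only the leading digits
}

min_java=11  # Requires 11+
if command -v java >/dev/null 2>&1; then
  # java -version writes to stderr, so redirect it into the pipe
  major=$(java -version 2>&1 | java_major)
  if [ "${major:-0}" -lt "$min_java" ]; then
    echo "Java ${major:-unknown} found; need ${min_java}+" >&2
  fi
fi
```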

## Docker setup

### Linux
```bash
sudo apt-get update && sudo apt-get install docker.io
sudo systemctl enable --now docker
sudo usermod -aG docker "$USER"
# Log out and back in for the group change to take effect
```

### macOS
Download, install, and start Docker Desktop: https://docker.com/products/docker-desktop

### Verify
```bash
docker run hello-world
```

## Singularity setup (HPC)

```bash
# Ubuntu/Debian (package availability varies by release)
sudo apt-get install singularity-container

# Or via conda
conda install -c conda-forge singularity
```

### Configure cache
```bash
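# On a cluster, this path must be visible to all compute nodes
export NXF_SINGULARITY_CACHEDIR="$HOME/.singularity/cache"
mkdir -p "$NXF_SINGULARITY_CACHEDIR"
# Persist the setting for future shells
echo 'export NXF_SINGULARITY_CACHEDIR="$HOME/.singularity/cache"' >> ~/.bashrc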
```
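The cache location can also live in a Nextflow config file, using the `singularity` scope. A minimal sketch, where the helper `write_singularity_config`, the file name, and the cache path are all hypothetical:

```bash
# Hypothetical helper: write a config enabling Singularity with a given cache
# $1 = output file, $2 = cache directory (assumed to contain no single quotes)
write_singularity_config() {
  cat > "$1" <<EOF
singularity {
    enabled    = true
    autoMounts = true
    cacheDir   = '$2'
}
EOF
}

# Usage (hypothetical file name and path):
#   write_singularity_config singularity.config /shared/singularity-cache
#   nextflow run nf-core/demo -profile test -c singularity.config --outdir test_demo
```

A config file can be shared across a group, so everyone reuses the same pulled images without editing their shell startup files.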

## nf-core tools (optional)

```bash
pip install nf-core
```

Useful commands:
```bash
nf-core list                    # Available pipelines
nf-core launch rnaseq           # Interactive parameter selection
nf-core download rnaseq -r 3.14.0  # Download for offline use
```
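Scripts that must run against both nf-core tools 2.x (`nf-core list`) and 3.x (`nf-core pipelines list`) can branch on the installed version. A minimal sketch, assuming `nf-core --version` prints text containing `version X.Y.Z`; the wrapper `nfcore_pipelines` is hypothetical.

```bash
# Hypothetical wrapper: pick the command form matching the installed version
nfcore_pipelines() {
  # Assumption: output contains "version X.Y.Z"; extract X
  major=$(nf-core --version 2>&1 | sed -n 's/.*version \([0-9][0-9]*\)\..*/\1/p' | head -n 1)
  # If parsing fails, assume 3.x
  if [ "${major:-3}" -ge 3 ]; then
    nf-core pipelines "$@"
  else
    nf-core "$@"
  fi
}

# Usage:
#   nfcore_pipelines download rnaseq -r 3.14.0
```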

## Verify installation

```bash
# With Singularity, use -profile test,singularity instead
nextflow run nf-core/demo -profile test,docker --outdir test_demo
ls test_demo/
```
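To run the same check on both laptops and clusters, a script can detect the container engine. A minimal sketch, assuming the pipeline defines `docker`, `apptainer`, and `singularity` profiles; the helper `pick_profile` and its preference order are hypothetical.

```bash
# Hypothetical helper: print the first usable container profile
pick_profile() {
  # `docker info` fails if the daemon is down or access is denied
  if command -v docker >/dev/null 2>&1 && docker info >/dev/null 2>&1; then
    echo docker
  elif command -v apptainer >/dev/null 2>&1; then
    echo apptainer    # Assumption: the pipeline defines this profile
  elif command -v singularity >/dev/null 2>&1; then
    echo singularity
  else
    echo "No container engine found" >&2
    return 1
  fi
}

# Usage:
#   profile=$(pick_profile) &&
#     nextflow run nf-core/demo -profile "test,$profile" --outdir test_demo
```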

## Common issues

**Java version wrong:**
```bash
export JAVA_HOME=/path/to/java11
```
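If you know where the right `java` binary is but not its install root, you can derive `JAVA_HOME` from it. A minimal sketch, assuming `readlink -f` is available and the JDK uses the usual `<root>/bin/java` layout; the helper `java_home_of` is hypothetical.

```bash
# Hypothetical helper: print the install root for a java binary
java_home_of() {
  # Follow symlinks (e.g. /usr/bin/java) to the real binary
  real=$(readlink -f "$1") || return 1
  [ -x "$real" ] || return 1
  # Assumption: layout is <root>/bin/java, so strip two path components
  dirname "$(dirname "$real")"
}

# Usage, for the java currently on PATH:
#   JAVA_HOME=$(java_home_of "$(command -v java)") && export JAVA_HOME
```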

**Docker permission denied:**
```bash
sudo usermod -aG docker "$USER"
# Log out and back in: existing sessions keep their old group list
```
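To tell whether the group is missing or just not yet active, compare the session's groups (`id -nG`) with the account's configured groups (`id -nG <user>`). A minimal sketch; the helper `docker_group_status` and its status words are hypothetical.

```bash
# Hypothetical helper
# $1 = groups of the current session, $2 = groups configured for the account
docker_group_status() {
  # Pad with spaces so only the whole word "docker" matches
  case " $1 " in *" docker "*) echo "active"; return 0 ;; esac
  case " $2 " in *" docker "*) echo "pending"; return 0 ;; esac
  echo "missing"
}

docker_group_status "$(id -nG)" "$(id -nG "$(id -un)")"
```

`pending` means a new login is needed; `missing` means the account has not been added to the group yet.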

**Nextflow not found:**
```bash
# For zsh (the macOS default), use ~/.zshrc in both commands
echo 'export PATH="$HOME/bin:$PATH"' >> ~/.bashrc
source ~/.bashrc
```
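
Each run of `echo ... >> ~/.bashrc` appends another copy of the line. For setup scripts that may be rerun, here is a minimal sketch of an idempotent append; the helper `append_once` is hypothetical.

```bash
# Hypothetical helper: append line $1 to file $2 unless it is already present
append_once() {
  # -x matches the whole line, -F treats it as a literal string
  grep -qxF -- "$1" "$2" 2>/dev/null || printf '%s\n' "$1" >> "$2"
}

# Usage (single quotes keep $HOME and $PATH unexpanded in the file):
#   append_once 'export PATH="$HOME/bin:$PATH"' ~/.bashrc
```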
