# nf-core/atacseq

**Version:** 2.1.2

**Official Documentation:** https://nf-co.re/atacseq/2.1.2/
**GitHub:** https://github.com/nf-core/atacseq

> **Note:** When updating to a new version, check the [releases page](https://github.com/nf-core/atacseq/releases) for breaking changes and update the version in commands below.

## Contents
- [Test command](#test-command)
- [Samplesheet format](#samplesheet-format)
- [Parameters](#parameters)
- [Output files](#output-files)
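- [Quality metrics](#quality-metrics)
- [Downstream analysis](#downstream-analysis)
- [Troubleshooting](#troubleshooting)
- [More Information](#more-information)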

## Test command

```bash
nextflow run nf-core/atacseq -r 2.1.2 -profile test,docker --outdir test_atacseq
```

Expected: a runtime of ~15 min, producing peak calls and BigWig tracks.

## Samplesheet format

```csv
sample,fastq_1,fastq_2,replicate
CONTROL,/path/to/ctrl_rep1_R1.fq.gz,/path/to/ctrl_rep1_R2.fq.gz,1
CONTROL,/path/to/ctrl_rep2_R1.fq.gz,/path/to/ctrl_rep2_R2.fq.gz,2
TREATMENT,/path/to/treat_rep1_R1.fq.gz,/path/to/treat_rep1_R2.fq.gz,1
TREATMENT,/path/to/treat_rep2_R1.fq.gz,/path/to/treat_rep2_R2.fq.gz,2
```

| Column | Required | Description |
|--------|----------|-------------|
| sample | Yes | Condition/group identifier |
| fastq_1 | Yes | Absolute path to R1 |
| fastq_2 | Yes | Absolute path to R2 (paired-end required) |
| replicate | Yes | Replicate number (integer) |
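
For paired-end data, the samplesheet can be generated from the FASTQ filenames. This is a minimal sketch, assuming files are named `<group>_rep<N>_R1.fq.gz` and `<group>_rep<N>_R2.fq.gz` as in the example above; `make_samplesheet` is a hypothetical helper, not part of the pipeline.

```bash
# Hypothetical helper: print a paired-end samplesheet for a FASTQ directory.
# Assumption: files are named <group>_rep<N>_R1.fq.gz with a matching _R2 file.
make_samplesheet() {
    dir=$(cd "$1" && pwd) || return 1          # resolve to an absolute path
    echo "sample,fastq_1,fastq_2,replicate"
    for r1 in "$dir"/*_rep*_R1.fq.gz; do
        [ -e "$r1" ] || continue               # skip the literal glob if nothing matched
        r2="${r1%_R1.fq.gz}_R2.fq.gz"
        if [ ! -e "$r2" ]; then
            echo "missing mate: $r2" >&2
            return 1
        fi
        base=$(basename "$r1" _R1.fq.gz)       # e.g. ctrl_rep1
        echo "${base%_rep*},$r1,$r2,${base##*_rep}"
    done
}
```

Usage: `make_samplesheet fastq/ > samplesheet.csv`. The `sample` column takes the filename prefix (for example `ctrl`), so rename groups afterward if needed.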

### Design file for differential analysis
```csv
sample,condition
CONTROL,control
TREATMENT,treatment
```

Use with `--deseq2_design design.csv`.
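
Tools such as DESeq2 expect one metadata row per library rather than one per group. The sketch below joins the samplesheet with the design file to produce that table. It assumes libraries are named `<sample>_REP<replicate>` (check this against your result files); `make_coldata` is a hypothetical helper.

```bash
# Hypothetical helper: make_coldata <samplesheet.csv> <design.csv>
# Assumption: library names follow <sample>_REP<replicate>.
make_coldata() {
    awk -F, -v OFS=, '
        # First file read (design): remember the condition for each sample
        NR == FNR { if (FNR > 1) cond[$1] = $2; next }
        # Second file read (samplesheet): replace its header
        FNR == 1 { print "library", "condition"; next }
        # Print each sample/replicate pair once, even if it spans several rows
        !seen[$1, $4]++ { print $1 "_REP" $4, cond[$1] }
    ' "$2" "$1"
}
```

Usage: `make_coldata samplesheet.csv design.csv > coldata.csv`.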

## Parameters

### Minimal run
```bash
nextflow run nf-core/atacseq -r 2.1.2 -profile docker \
    --input samplesheet.csv --outdir results --genome GRCh38 --read_length 50
```

### Common parameters

| Parameter | Default | Description |
|-----------|---------|-------------|
| `--genome` | - | `GRCh38`, `GRCh37`, `mm10` |
| `--read_length` | 50 | Read length for MACS2 optimization |
| `--narrow_peak` | true | Narrow peaks (false for broad) |
| `--mito_name` | chrM | Mitochondrial chromosome name |
| `--keep_mito` | false | Keep mitochondrial reads |
| `--min_reps_consensus` | 1 | Min replicates for consensus peaks |
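
One way to choose `--read_length` is to measure the raw reads and round to the nearest accepted value. This sketch uses the values 50, 75, 100, and 150; `nearest_read_length` is a hypothetical helper.

```bash
# Hypothetical helper: suggest a --read_length value from a gzipped FASTQ.
# Values: 50, 75, 100, and 150.
nearest_read_length() {
    gzip -dc "$1" | head -n 4000 | awk '
        # Line 2 of each 4-line record is the sequence; track the longest one
        NR % 4 == 2 && length($0) > max { max = length($0) }
        END {
            n = split("50 75 100 150", opt, " ")
            best = opt[1]
            for (i = 2; i <= n; i++) {
                d = opt[i] - max; if (d < 0) d = -d   # distance to this option
                b = best - max;   if (b < 0) b = -b   # distance to current best
                if (d < b) best = opt[i]
            }
            print best
        }'
}
```

Usage: `--read_length "$(nearest_read_length /path/to/ctrl_rep1_R1.fq.gz)"`. Only the first 1,000 reads are inspected.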

### Differential accessibility
```bash
--deseq2_design design.csv
```

## Output files

```
results/
├── bwa/mergedLibrary/
│   ├── *.mLb.mkD.sorted.bam     # Filtered, deduplicated alignments
│   └── bigwig/
│       └── *.bigWig             # Coverage tracks
├── macs2/narrowPeak/
│   ├── *.narrowPeak             # Peak calls
│   └── consensus/
│       └── consensus_peaks.bed  # Merged peaks across replicates
├── deeptools/
│   ├── plotFingerprint/         # Library complexity
│   └── plotProfile/             # TSS enrichment
├── deseq2/                      # If --deseq2_design provided
└── multiqc/
```

**Key outputs:**
- `*.mLb.mkD.sorted.bam`: Analysis-ready alignments
- `*.narrowPeak`: MACS2 peak calls (BED format)
- `consensus_peaks.bed`: Consensus peaks across replicates
- `*.bigWig`: Genome browser tracks

## Quality metrics

| Metric | Good | Acceptable | Poor |
|--------|------|------------|------|
| Mapped reads | >80% | 60-80% | <60% |
| Mitochondrial | <20% | 20-40% | >40% |
| Duplicates | <30% | 30-50% | >50% |
| FRiP (fraction of reads in peaks) | >30% | 15-30% | <15% |
| TSS enrichment | >6 | 4-6 | <4 |
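
The mitochondrial row can be checked directly from `samtools idxstats` output (columns: name, length, mapped, unmapped). This is a minimal sketch using the thresholds in the table; `grade_mito` is a hypothetical helper, and it assumes the input BAM has not yet had mitochondrial reads removed.

```bash
# Hypothetical helper: read samtools idxstats output on stdin and grade it.
# Assumption: input comes from a BAM before mitochondrial filtering.
grade_mito() {
    awk -F '\t' -v mito="${1:-chrM}" '
        # Column 3 holds the mapped read count for each reference sequence
        { total += $3; if ($1 == mito) m += $3 }
        END {
            if (total == 0) exit 1              # no mapped reads to grade
            pct = 100 * m / total
            grade = (pct < 20) ? "Good" : ((pct <= 40) ? "Acceptable" : "Poor")
            printf "%.1f%% %s\n", pct, grade
        }'
}
```

Usage: `samtools idxstats unfiltered.bam | grade_mito chrM`, where `unfiltered.bam` is a placeholder for an indexed BAM.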

**Fragment size**: Should show nucleosomal periodicity (~50bp nucleosome-free, ~200bp mono-nucleosome).
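
To inspect the periodicity by hand, one option is to bin the template length (SAM column 9) of properly paired reads. The sketch below assumes paired-end data; the `fragment_histogram` helper, the 10 bp bin width, and the 1,000 bp cap are illustrative choices.

```bash
# Hypothetical helper: read SAM records on stdin, print bin_start and count.
# Assumptions: paired-end data, 10 bp bins, fragments above 1000 bp ignored.
fragment_histogram() {
    awk -F '\t' -v OFS='\t' '
        /^@/ { next }                                       # skip header lines
        # Positive TLEN appears on one mate only, so each pair counts once
        $9 > 0 && $9 <= 1000 { h[int($9 / 10) * 10]++ }
        END { for (bin in h) print bin, h[bin] }
    ' | sort -n
}
```

Usage: `samtools view -f 2 sample.bam | fragment_histogram > fragments.tsv`, where `sample.bam` is a placeholder and `-f 2` keeps properly paired reads.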

## Downstream analysis

```r
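library(ChIPseeker)
library(GenomicRanges)
library(rtracklayer)                        # provides import()
library(TxDb.Hsapiens.UCSC.hg38.knownGene)  # hg38 gene models

peaks <- import("consensus_peaks.bed")      # BED to GRanges; adjust the path to your results
peakAnno <- annotatePeak(peaks, TxDb = TxDb.Hsapiens.UCSC.hg38.knownGene)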
```

**Motif analysis (HOMER):**
```bash
findMotifsGenome.pl consensus_peaks.bed hg38 motifs/ -size 200
```

## Troubleshooting

**Low FRiP**: Check library complexity in `plotFingerprint/`. May indicate over-transposition.
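
FRiP can be approximated as mapped reads overlapping a peak divided by all mapped reads. This sketch assumes `samtools` is installed and counts any overlap with a peak, so the result may differ from the value the pipeline reports; `frip` is a hypothetical helper.

```bash
# Hypothetical helper: frip <alignments.bam> <peaks file>
# Assumption: any overlap with a peak interval counts as "in peak".
frip() {
    total=$(samtools view -c -F 4 "$1")              # all mapped reads
    in_peaks=$(samtools view -c -F 4 -L "$2" "$1")   # mapped reads overlapping a peak
    awk -v a="$in_peaks" -v b="$total" \
        'BEGIN { if (b == 0) exit 1; printf "%.1f%%\n", 100 * a / b }'
}
```

Usage: `frip sample.bam sample.narrowPeak` (both names are placeholders), then compare the result with the FRiP row in the quality metrics table.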

**Few peaks**: Lower threshold with `--macs_qvalue 0.1` or use `--narrow_peak false` for broader peaks.

**High duplicates**: Normal for low-input samples; the pipeline removes duplicates by default.

## More Information

- **Full parameter list:** https://nf-co.re/atacseq/2.1.2/parameters/
- **Output documentation:** https://nf-co.re/atacseq/2.1.2/docs/output/
- **Usage documentation:** https://nf-co.re/atacseq/2.1.2/docs/usage/
