# nf-core/rnaseq

**Version:** 3.22.2

**Official Documentation:** https://nf-co.re/rnaseq/3.22.2/
**GitHub:** https://github.com/nf-core/rnaseq

> **Note:** When updating to a new version, check the [releases page](https://github.com/nf-core/rnaseq/releases) for breaking changes and update the version in commands below.

## Contents
- [Test command](#test-command)
- [Samplesheet format](#samplesheet-format)
- [Parameters](#parameters)
- [Output files](#output-files)
- [Downstream analysis](#downstream-analysis)
- [Troubleshooting](#troubleshooting)
- [More Information](#more-information)

## Test command

```bash
nextflow run nf-core/rnaseq -r 3.22.2 -profile test,docker --outdir test_rnaseq
```

Expected: ~15 min, creates `multiqc/multiqc_report.html`.
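
To confirm the test run finished, a minimal sketch that searches for the report instead of hard-coding its path. `find_multiqc_report` is a hypothetical helper, and it assumes the report sits somewhere under `<outdir>/multiqc/`.

```bash
# Hypothetical helper: print the MultiQC report path, or fail if there is none.
# Assumption: the report is somewhere under <outdir>/multiqc/.
find_multiqc_report() {
    local outdir="$1" report
    report=$(find "$outdir/multiqc" -name multiqc_report.html 2>/dev/null | head -n 1)
    if [ -n "$report" ]; then
        echo "$report"
    else
        echo "No MultiQC report under $outdir" >&2
        return 1
    fi
}
```

Usage: `find_multiqc_report test_rnaseq`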

## Samplesheet format

```csv
sample,fastq_1,fastq_2,strandedness
CONTROL_REP1,/path/to/ctrl1_R1.fq.gz,/path/to/ctrl1_R2.fq.gz,auto
CONTROL_REP2,/path/to/ctrl2_R1.fq.gz,/path/to/ctrl2_R2.fq.gz,auto
TREATMENT_REP1,/path/to/treat1_R1.fq.gz,/path/to/treat1_R2.fq.gz,auto
```

| Column | Required | Values |
|--------|----------|--------|
| sample | Yes | Alphanumeric, underscores allowed |
| fastq_1 | Yes | Absolute path to R1 |
| fastq_2 | No | Absolute path to R2 (empty for single-end) |
| strandedness | Yes | `auto`, `forward`, `reverse`, `unstranded` |
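
A minimal sketch for building this file from a directory of reads. `make_samplesheet` is a hypothetical helper, and it assumes files are named `<sample>_R1.fq.gz` and `<sample>_R2.fq.gz`; adjust the suffixes to match your data.

```bash
# Hypothetical helper: print a samplesheet for every R1 file in a directory.
# Assumption: files are named <sample>_R1.fq.gz and <sample>_R2.fq.gz.
make_samplesheet() {
    local dir r1 r2 sample
    dir=$(cd "$1" && pwd) || return 1        # resolve to an absolute path
    echo "sample,fastq_1,fastq_2,strandedness"
    for r1 in "$dir"/*_R1.fq.gz; do
        [ -e "$r1" ] || continue             # glob matched nothing
        sample=$(basename "$r1" _R1.fq.gz)
        r2="${r1%_R1.fq.gz}_R2.fq.gz"
        [ -e "$r2" ] || r2=""                # no mate: single-end row
        echo "${sample},${r1},${r2},auto"
    done
}
```

Usage: `make_samplesheet /path/to/fastq > samplesheet.csv`. Sample names come from the file names, so rename them (e.g. `CONTROL_REP1`) if needed.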

**Strandedness guide:**
- `auto`: Inferred from data (recommended)
- `forward`: TruSeq Stranded, dUTP protocols
- `reverse`: Ligation-based protocols
- `unstranded`: Non-stranded protocols

## Parameters

### Minimal run
```bash
nextflow run nf-core/rnaseq -r 3.22.2 -profile docker \
    --input samplesheet.csv --outdir results --genome GRCh38
```

### Common parameters

| Parameter | Default | Description |
|-----------|---------|-------------|
| `--aligner` | `star_salmon` | Options: `star_salmon`, `star_rsem`, `hisat2` |
| `--genome` | - | `GRCh38`, `GRCh37`, `mm10`, `BDGP6` |
| `--pseudo_aligner` | - | Set to `salmon` for pseudo-alignment only |
| `--skip_trimming` | false | Skip adapter trimming |
| `--skip_alignment` | false | Pseudo-alignment only |
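
A sketch of a pseudo-alignment-only run, which sets `--pseudo_aligner` and `--skip_alignment` together. The wrapper name `run_pseudo_only` is hypothetical; the flags are the ones in the table.

```bash
# Hypothetical wrapper: quantify with Salmon and skip genome alignment.
# Arguments: samplesheet, output directory, genome key.
run_pseudo_only() {
    nextflow run nf-core/rnaseq -r 3.22.2 -profile docker \
        --input "$1" --outdir "$2" --genome "$3" \
        --pseudo_aligner salmon --skip_alignment
}
```

Usage: `run_pseudo_only samplesheet.csv results GRCh38`. Quantification should then appear under `salmon/` rather than `star_salmon/`, with no BAM files.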

### Custom reference
```bash
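# --star_index is optional; the index is built from the FASTA and GTF if omitted
nextflow run nf-core/rnaseq -r 3.22.2 -profile docker \
    --input samplesheet.csv --outdir results \
    --fasta /path/to/genome.fa \
    --gtf /path/to/annotation.gtf \
    --star_index /path/to/star/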
```

## Output files

```
results/
├── star_salmon/
│   ├── salmon.merged.gene_counts.tsv    # Raw counts for DESeq2
│   ├── salmon.merged.gene_tpm.tsv       # TPM values
│   └── *.bam                            # Alignments
├── multiqc/
│   └── multiqc_report.html              # QC summary
└── pipeline_info/
```

**Key outputs:**
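- `salmon.merged.gene_counts.tsv`: Estimated gene counts (can be fractional); input for DESeq2/edgeR
- `salmon.merged.gene_tpm.tsv`: Expression normalized for length and sequencing depth (TPM); not a substitute for counts in DESeq2/edgeR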
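
TPM values are scaled per sample, so each sample column should sum to roughly 1,000,000. A minimal sanity check, assuming the first two columns are `gene_id` and `gene_name` and the rest are samples (`tpm_totals` is a hypothetical helper):

```bash
# Hypothetical helper: print each sample name with its summed TPM.
# Assumption: columns 1-2 are gene_id and gene_name; samples start at column 3.
tpm_totals() {
    awk -F'\t' '
        NR == 1 { n = NF; for (i = 3; i <= n; i++) name[i] = $i; next }
        { for (i = 3; i <= n; i++) total[i] += $i }
        END { for (i = 3; i <= n; i++) printf "%s\t%.0f\n", name[i], total[i] }
    ' "$1"
}
```

Usage: `tpm_totals results/star_salmon/salmon.merged.gene_tpm.tsv`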

## Downstream analysis

```r
library(DESeq2)
counts <- read.delim("salmon.merged.gene_counts.tsv", row.names=1)
coldata <- data.frame(
    condition = factor(c("control", "control", "treatment", "treatment"))
)
dds <- DESeqDataSetFromMatrix(
    countData = round(counts),
    colData = coldata,
    design = ~ condition
)
dds <- DESeq(dds)
res <- results(dds, contrast = c("condition", "treatment", "control"))
```

## Troubleshooting

**STAR index fails**: Increase memory with `--max_memory '64.GB'` or provide pre-built `--star_index`.
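
A minimal sketch of a per-process memory override. `write_star_config` is a hypothetical helper, and the process name pattern `STAR_GENOMEGENERATE.*` is an assumption; check it against the name shown in the failed task's error message.

```bash
# Hypothetical helper: write a Nextflow config that sets STAR indexing memory.
# Arguments: output file, memory in GB.
# Assumption: the indexing process name matches STAR_GENOMEGENERATE.*
write_star_config() {
    cat > "$1" <<EOF
process {
    withName: 'STAR_GENOMEGENERATE.*' {
        memory = ${2}.GB
    }
}
EOF
}
```

Usage: `write_star_config star_memory.config 64`, then rerun with `-c star_memory.config -resume` to reuse completed tasks.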

**Low alignment rate**: Verify that the reference genome matches the sample species, and check the FastQC results for adapter contamination.
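
To see which samples are affected, a sketch that lists the uniquely mapped percentage from each STAR summary log. `unique_rates` is a hypothetical helper, and the `<sample>.Log.final.out` naming and `star_salmon/log/` location are assumptions.

```bash
# Hypothetical helper: print sample name and STAR "Uniquely mapped reads %".
# Assumption: logs are named <sample>.Log.final.out in the given directory.
unique_rates() {
    local log
    for log in "$1"/*.Log.final.out; do
        [ -e "$log" ] || continue   # glob matched nothing
        awk -F'|' -v s="$(basename "$log" .Log.final.out)" \
            '/Uniquely mapped reads %/ { gsub(/[ \t]/, "", $2); print s "\t" $2 }' "$log"
    done
}
```

Usage: `unique_rates results/star_salmon/log`. A low rate in every sample points toward the reference; a low rate in one sample points toward that library.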

**Strandedness detection fails**: Specify explicitly with `--strandedness reverse`.
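
A minimal sketch that rewrites the samplesheet's `strandedness` column for every sample. `set_strandedness` is a hypothetical helper, and it assumes the four-column layout from the samplesheet section, no quoted commas, and one library protocol for all samples.

```bash
# Hypothetical helper: print the samplesheet with column 4 set to a fixed value.
# Assumption: strandedness is column 4 and no field contains a comma.
set_strandedness() {
    # Leave the header and any blank lines unchanged
    awk -F, -v OFS=, -v s="$2" 'NR > 1 && NF { $4 = s } 1' "$1"
}
```

Usage: `set_strandedness samplesheet.csv reverse > samplesheet.reverse.csv`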

## More Information

- **Full parameter list:** https://nf-co.re/rnaseq/3.22.2/parameters/
- **Output documentation:** https://nf-co.re/rnaseq/3.22.2/docs/output/
- **Usage documentation:** https://nf-co.re/rnaseq/3.22.2/docs/usage/
