# nf-core/sarek

**Version:** 3.7.1

**Official Documentation:** https://nf-co.re/sarek/3.7.1/
**GitHub:** https://github.com/nf-core/sarek

> **Note:** When updating to a new version, check the [releases page](https://github.com/nf-core/sarek/releases) for breaking changes and update the version in commands below.

## Contents
- [Test command](#test-command)
- [Samplesheet format](#samplesheet-format)
- [Variant calling modes](#variant-calling-modes)
- [Parameters](#parameters)
- [Output files](#output-files)
- [Troubleshooting](#troubleshooting)
- [More Information](#more-information)

## Test command

```bash
nextflow run nf-core/sarek -r 3.7.1 -profile test,docker --outdir test_sarek
```

Expected: ~20 min, creates aligned BAMs and variant calls.

## Samplesheet format

### From FASTQ
```csv
patient,sample,lane,fastq_1,fastq_2
patient1,tumor,L001,/path/to/tumor_L001_R1.fq.gz,/path/to/tumor_L001_R2.fq.gz
patient1,tumor,L002,/path/to/tumor_L002_R1.fq.gz,/path/to/tumor_L002_R2.fq.gz
patient1,normal,L001,/path/to/normal_R1.fq.gz,/path/to/normal_R2.fq.gz
```

### From BAM/CRAM
```csv
patient,sample,bam,bai
patient1,tumor,/path/to/tumor.bam,/path/to/tumor.bam.bai
patient1,normal,/path/to/normal.bam,/path/to/normal.bam.bai
```
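
Already-aligned input usually means starting after the mapping step, which sarek controls with `--step`. A minimal sketch for files that are already recalibrated and aligned to the `GRCh38` reference; `run_from_aligned` is a hypothetical wrapper, not part of the pipeline.

```bash
# Hypothetical wrapper: start sarek from a BAM/CRAM samplesheet.
# $1 = samplesheet, $2 = starting step (defaults to variant_calling)
# For reads aligned to the GRCh38 reference.
run_from_aligned() {
    nextflow run nf-core/sarek -r 3.7.1 -profile docker \
        --input "$1" --outdir results --genome GRCh38 \
        --step "${2:-variant_calling}" \
        --tools haplotypecaller,snpeff
}
```

For BAMs that still need duplicate marking and recalibration, `run_from_aligned samplesheet.csv markduplicates` starts earlier in preprocessing.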

### With tumor/normal status
```csv
patient,sample,lane,fastq_1,fastq_2,status
patient1,tumor,L001,tumor_R1.fq.gz,tumor_R2.fq.gz,1
patient1,normal,L001,normal_R1.fq.gz,normal_R2.fq.gz,0
```

`status`: 0 = normal, 1 = tumor
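
For runs with many lanes, the samplesheet can be generated from file names. A minimal sketch, assuming files are named `<sample>_<lane>_R1.fq.gz` / `<sample>_<lane>_R2.fq.gz` and that tumor sample names contain `tumor`; `make_samplesheet` is a hypothetical helper.

```bash
# Hypothetical helper: print a samplesheet for one patient.
# $1 = patient ID, $2 = directory of FASTQ files
# Assumed naming: <sample>_<lane>_R1.fq.gz and <sample>_<lane>_R2.fq.gz
make_samplesheet() {
    patient=$1
    dir=$2
    echo "patient,sample,lane,fastq_1,fastq_2,status"
    for r1 in "$dir"/*_R1.fq.gz; do
        [ -e "$r1" ] || continue              # glob matched nothing
        r2="${r1%_R1.fq.gz}_R2.fq.gz"
        if [ ! -e "$r2" ]; then
            echo "missing mate for $r1" >&2
            return 1
        fi
        base=$(basename "$r1" _R1.fq.gz)
        sample=${base%_*}                     # everything before the last underscore
        lane=${base##*_}                      # everything after the last underscore
        case "$sample" in                     # assumption: "tumor" in the name marks a tumor
            *tumor*) is_tumor=1 ;;
            *)       is_tumor=0 ;;
        esac
        echo "$patient,$sample,$lane,$r1,$r2,$is_tumor"
    done
}
```

Usage: `make_samplesheet patient1 /path/to/fastq > samplesheet.csv`. Passing an absolute directory keeps the paths valid wherever Nextflow is launched.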

## Variant calling modes

### Germline (single sample)
```bash
nextflow run nf-core/sarek -r 3.7.1 -profile docker \
    --input samplesheet.csv --outdir results --genome GRCh38 \
    --tools haplotypecaller,snpeff
```

### Somatic (tumor-normal pair)
```bash
nextflow run nf-core/sarek -r 3.7.1 -profile docker \
    --input samplesheet.csv --outdir results --genome GRCh38 \
    --tools mutect2,strelka,snpeff
```

### WES (exome)
```bash
nextflow run nf-core/sarek -r 3.7.1 -profile docker \
    --input samplesheet.csv --outdir results --genome GRCh38 \
    --wes --intervals /path/to/targets.bed \
    --tools haplotypecaller,snpeff
```

### Joint germline (cohort)
```bash
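nextflow run nf-core/sarek -r 3.7.1 -profile docker --input samplesheet.csv \
    --outdir results --genome GRCh38 --tools haplotypecaller --joint_germline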
```

## Parameters

### Available tools

**Germline callers:**
- `haplotypecaller`: GATK HaplotypeCaller
- `freebayes`: FreeBayes
- `deepvariant`: DeepVariant (GPU optional)
- `strelka`: Strelka2 germline

**Somatic callers:**
- `mutect2`: GATK Mutect2
- `strelka`: Strelka2 somatic
- `manta`: Structural variants

**CNV callers:**
- `ascat`: Copy number
- `controlfreec`: CNV detection
- `tiddit`: SV calling

**Annotation:**
- `snpeff`: Functional annotation
- `vep`: Variant Effect Predictor

### Key parameters

| Parameter | Default | Description |
|-----------|---------|-------------|
| `--tools` | - | Comma-separated list of tools |
| `--genome` | - | `GRCh38`, `GRCh37` |
| `--wes` | false | Exome mode (requires `--intervals`) |
| `--intervals` | - | BED file for targeted regions |
| `--joint_germline` | false | Joint calling for cohorts |
| `--skip_bqsr` | false | Skip base quality recalibration |
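
These parameters can also be kept in a file and passed with Nextflow's `-params-file` option, which makes a run easier to repeat. A minimal sketch for an exome run; the file name `params.yaml` is an assumption.

```bash
# Write pipeline parameters as YAML (keys drop the leading "--").
# Assumption: file name params.yaml.
cat > params.yaml <<'EOF'
input: samplesheet.csv
outdir: results
genome: GRCh38
tools: haplotypecaller,snpeff
wes: true
intervals: /path/to/targets.bed
EOF
```

Run it with `nextflow run nf-core/sarek -r 3.7.1 -profile docker -params-file params.yaml`. Single-dash options such as `-profile` and `-r` belong to Nextflow itself and stay on the command line.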

## Output files

```
results/
├── preprocessing/
│   └── recalibrated/           # Analysis-ready BAMs
│       └── *.recal.bam
├── variant_calling/
│   ├── haplotypecaller/        # Germline VCFs
│   ├── mutect2/                # Somatic VCFs (filtered)
│   └── strelka/
├── annotation/
│   └── snpeff/                 # Annotated VCFs
└── multiqc/
```
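
A quick sanity check on this layout is to count `PASS` records in each call set. A minimal sketch, assuming compressed `*.vcf.gz` files under `variant_calling/` and gVCFs ending in `.g.vcf.gz` or `.genome.vcf.gz`; `count_pass` is a hypothetical helper.

```bash
# Hypothetical helper: print "<PASS count><TAB><path>" for each VCF.
# $1 = results directory
# Assumption: gVCFs end in .g.vcf.gz or .genome.vcf.gz and are excluded.
count_pass() {
    find "$1/variant_calling" -name '*.vcf.gz' \
        ! -name '*.g.vcf.gz' ! -name '*.genome.vcf.gz' | sort |
    while IFS= read -r vcf; do
        # Skip header lines; column 7 of a VCF record is FILTER
        n=$(gzip -dc "$vcf" | awk -F'\t' '!/^#/ && $7 == "PASS" { n++ } END { print n + 0 }')
        printf '%s\t%s\n' "$n" "$vcf"
    done
}
```

Usage: `count_pass results`. Unfiltered VCFs typically carry `.` in the FILTER column and will report 0, which is not by itself a failure.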

## Troubleshooting

**BQSR fails**: Check known sites available for genome. Skip with `--skip_bqsr` for non-standard references.

**Mutect2 reports no variants**: Verify the tumor/normal pairing in the samplesheet. Paired samples must share a `patient` ID and have `status` set to 1 (tumor) and 0 (normal).
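
The pairing can be checked before launching a run. A minimal sketch, assuming a plain CSV without quoted fields; `check_pairs` is a hypothetical helper that lists patients lacking either a tumor or a normal row.

```bash
# Hypothetical helper: exit non-zero if any patient lacks a tumor or a normal row.
# $1 = samplesheet (assumption: plain CSV, no quoted fields)
check_pairs() {
    awk -F, '
        { sub(/\r$/, "") }                    # tolerate CRLF line endings
        NR == 1 {                             # map column names to positions
            for (i = 1; i <= NF; i++) col[$i] = i
            if (!("status" in col)) { print "no status column"; bad = 1; exit }
            next
        }
        NF {                                  # skip blank lines
            p = $(col["patient"])
            seen[p] = 1
            if ($(col["status"]) == 1) tumor[p] = 1; else normal[p] = 1
        }
        END {
            for (p in seen)
                if (!(p in tumor) || !(p in normal)) { print "unpaired: " p; bad = 1 }
            exit bad + 0
        }
    ' "$1"
}
```

Usage: `check_pairs samplesheet.csv`. An unpaired patient may be intentional (for example, a tumor-only sample), so treat each report as a prompt to check rather than an error.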

**Out of memory**: `--max_memory '128.GB'` for WGS.
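
A memory limit only caps requests, so a task that keeps failing may also need a larger request of its own. A minimal sketch, assuming Nextflow 24.04 or later; the file name `memory.config`, the 64 GB request, and the `GATK4_MARKDUPLICATES` selector are illustrative and should be replaced with the process named in the error message.

```bash
# Assumptions: file name, 64 GB request, and process selector are illustrative.
cat > memory.config <<'EOF'
process {
    // Upper bound applied to every task
    resourceLimits = [ memory: 128.GB ]

    // Larger request for one process, growing with each retry
    withName: 'GATK4_MARKDUPLICATES' {
        memory = { 64.GB * task.attempt }
    }
}
EOF
```

Add `-c memory.config -resume` to the original command so that completed tasks are reused.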

**DeepVariant GPU**: Ensure the NVIDIA Docker runtime is installed and configured so containers can access the GPU.

## More Information

- **Full parameter list:** https://nf-co.re/sarek/3.7.1/parameters/
- **Output documentation:** https://nf-co.re/sarek/3.7.1/docs/output/
- **Usage documentation:** https://nf-co.re/sarek/3.7.1/docs/usage/
