# Troubleshooting

Quick fixes for common nf-core pipeline issues.

## Contents
- [Exit Codes](#exit-codes)
- [HPC/Singularity Issues](#hpcsingularity-issues)
- [Pipeline Failures](#pipeline-failures)
- [RNA-seq Specific](#rna-seq-specific)
- [Sarek Specific](#sarek-specific)
- [ATAC-seq Specific](#atac-seq-specific)
- [Resource Management](#resource-management)
- [Getting Help](#getting-help)

## Exit Codes

Common exit codes, most of which indicate resource issues (per [nf-core docs](https://nf-co.re/docs/usage/troubleshooting/crash_halfway)):

| Code | Cause | Fix |
|------|-------|-----|
| 137 | Out of memory | `--max_memory '32.GB'` or `'64.GB'` for WGS |
| 143 | Out of memory | `--max_memory '32.GB'` or `'64.GB'` for WGS |
| 104, 134, 139, 247 | Out of memory | Increase `--max_memory` |
| 1 | General error | Check `.nextflow.log` for details |

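Most pipelines auto-retry a failed task with 2x, then 3x, resources before failing. `--max_memory` only caps those requests, so raising it helps only when the cap is below what the task asks for.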
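Shells report a signal death as 128 plus the signal number, so codes above 128 can often be decoded. A minimal sketch; `exit_signal` is a hypothetical helper, not part of Nextflow:

```bash
# Hypothetical helper: print the signal implied by an exit code, if any
exit_signal() {
    # Codes above 128 conventionally mean "killed by signal (code - 128)"
    if [ "$1" -gt 128 ] && sig=$(kill -l "$(($1 - 128))" 2>/dev/null); then
        echo "SIG$sig"
    else
        echo "no signal"
    fi
}
```

For example, `exit_signal 137` prints `SIGKILL`. The signal says how the task died, not why, so confirm against the task or scheduler logs.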

## HPC/Singularity Issues

### Singularity cache issues
```bash
# Reuse pulled images across runs; the path must be visible to all compute nodes
export NXF_SINGULARITY_CACHEDIR="$HOME/.singularity/cache"
mkdir -p "$NXF_SINGULARITY_CACHEDIR"
```

### Using Singularity instead of Docker
On HPC systems without Docker, use Singularity:
```bash
nextflow run nf-core/<pipeline> -profile singularity ...
```
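The profile choice can be scripted. A minimal sketch, assuming Docker is preferred whenever its daemon is reachable; `pick_profile` is a hypothetical helper:

```bash
# Hypothetical helper: print a usable container profile name
pick_profile() {
    # Assumption: Docker counts only if the current user can reach the daemon
    if command -v docker >/dev/null 2>&1 && docker info >/dev/null 2>&1; then
        echo docker
    elif command -v singularity >/dev/null 2>&1; then
        echo singularity
    else
        echo "no container engine found" >&2
        return 1
    fi
}
```

Usage: `nextflow run nf-core/<pipeline> -profile "$(pick_profile)" ...`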

> **Note**: For basic environment setup (Docker, Nextflow, Java installation), see the inline instructions in Step 1 of SKILL.md.

## Pipeline Failures

### Container pull failed
- Check network connectivity
- Try: `-profile singularity` instead of docker
- For offline: `nf-core download <pipeline> -r <version>`

### "No such file" errors
- Use **absolute paths** in samplesheet
- Verify files exist: `ls /path/to/file`
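Both checks can be run over a whole samplesheet at once. A minimal sketch, assuming an unquoted CSV with a header row and file paths in columns 2 and 3; `check_samplesheet` is a hypothetical helper:

```bash
# Hypothetical helper: report relative or missing paths in a samplesheet
check_samplesheet() {
    # Assumption: paths are in columns 2 and 3; skip the header, drop CRs
    tail -n +2 "$1" | tr -d '\r' | cut -d, -f2,3 | tr ',' '\n' |
    while IFS= read -r path; do
        case "$path" in
            '' | *://*) ;;  # empty field (single-end) or remote URL: skip
            /*) [ -f "$path" ] || echo "missing: $path" ;;
            *) echo "relative: $path" ;;
        esac
    done
}
```

`check_samplesheet samplesheet.csv` prints nothing when every local path is absolute and exists.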

### Resume not working
```bash
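# Resume needs both the work directory and the .nextflow/ cache
ls -la work/ .nextflow/

# Re-run from the same launch directory with -resume (single dash)
nextflow run nf-core/<pipeline> ... -resume

# Last resort: force a clean restart (deletes cached results, history, and logs)
rm -rf work/ .nextflow*
nextflow run nf-core/<pipeline> ...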
```

## RNA-seq Specific

### STAR index fails
- Raise the memory cap: `--max_memory '64.GB'`
- Or provide pre-built: `--star_index /path/to/star/`
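To raise what the indexing step actually requests, a `withName` selector in a custom config is one option. A minimal sketch; `memory_override` is a hypothetical helper, and the process name `STAR_GENOMEGENERATE` is an assumption to confirm against the failing task in your log:

```bash
# Hypothetical helper: print a Nextflow config overriding one process's memory
memory_override() {
    # $1 = process name (assumed to match the pipeline), $2 = memory, e.g. 64.GB
    cat <<EOF
process {
    withName: '$1' {
        memory = $2
    }
}
EOF
}
```

Usage: `memory_override STAR_GENOMEGENERATE 64.GB > star.config`, then add `-c star.config -resume` to the run command.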

### Low alignment rate
- Verify the reference genome matches the sample species
- Check FastQC reports for adapter contamination
- Try a different aligner: `--aligner hisat2`

### Strandedness detection fails
- Specify explicitly: `--strandedness reverse`
- Common values: `forward`, `reverse`, `unstranded`
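A minimal sketch for applying one value to every sample, assuming an unquoted CSV samplesheet whose header has a `strandedness` column (the nf-core/rnaseq 3.x layout); `set_strandedness` is a hypothetical helper:

```bash
# Hypothetical helper: print the samplesheet with strandedness set on every row
set_strandedness() {
    awk -F, -v OFS=, -v value="$2" '
        { sub(/\r$/, "") }
        # Assumption: the header names a "strandedness" column
        NR == 1 { for (i = 1; i <= NF; i++) if ($i == "strandedness") col = i; print; next }
        col && NF { $col = value }
        { print }
    ' "$1"
}
```

Usage: `set_strandedness samplesheet.csv reverse > samplesheet.fixed.csv`. This suits runs where all samples share one library prep.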

## Sarek Specific

### BQSR fails
- Check known sites for genome
- Skip for non-standard references: `--skip_bqsr`

### Mutect2 no variants
- Verify tumor/normal pairing
- Check samplesheet `status` column: 0=normal, 1=tumor
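The pairing check can be sketched as below, assuming an unquoted CSV samplesheet with `patient` and `status` header columns; `unpaired_patients` is a hypothetical helper:

```bash
# Hypothetical helper: list patients lacking a normal (0) or a tumor (1) row
unpaired_patients() {
    awk -F, '
        { sub(/\r$/, "") }
        # Assumption: the header names "patient" and "status" columns
        NR == 1 { for (i = 1; i <= NF; i++) col[$i] = i; next }
        NF {
            p = $(col["patient"])
            seen[p] = 1
            has[p, $(col["status"])] = 1
        }
        END { for (p in seen) if (!((p, 0) in has) || !((p, 1) in has)) print p }
    ' "$1" | sort
}
```

Any patient printed has no tumor/normal pair; that is expected only for deliberate tumor-only or germline samples.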

### Out of memory for WGS
```bash
nextflow run nf-core/sarek ... --max_memory '128.GB' --max_cpus 16
```

### DeepVariant GPU issues
- Ensure the NVIDIA container runtime is configured for Docker
- Or run in CPU mode (slower)

## ATAC-seq Specific

### Low FRiP score
- Check library complexity in `plotFingerprint/`
- May indicate over-transposition
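FRiP is the fraction of mapped reads that overlap called peaks. A rough spot check, assuming `samtools` is installed and the peaks are in a BED-like file; `frip` is a hypothetical helper, and its value may differ from the pipeline's own calculation:

```bash
# Hypothetical helper: frip <bam> <peaks.bed>; assumes samtools is on PATH
frip() {
    # -F 2308 excludes unmapped (4), secondary (256), supplementary (2048) records
    total=$(samtools view -c -F 2308 "$1")
    # -L keeps only alignments overlapping the BED regions
    in_peaks=$(samtools view -c -F 2308 -L "$2" "$1")
    awk -v a="$in_peaks" -v b="$total" \
        'BEGIN { if (b > 0) printf "%.3f\n", a / b; else print "NA" }'
}
```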

### Few peaks called
- Lower threshold: `--macs_qvalue 0.1`
- Use broad peaks: `--narrow_peak false`

### High duplicates
- Normal for low-input samples
- Pipeline removes by default
- Consider deeper sequencing

## Resource Management

### Set resource limits
```bash
# Upper bounds on what any single task may request
nextflow run nf-core/<pipeline> ... --max_cpus 8 --max_memory '32.GB' --max_time '24.h'
```
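Pipelines built on the nf-core/tools 3.0+ template drop the `--max_*` parameters in favor of Nextflow's `resourceLimits` directive (Nextflow 24.04+). A minimal sketch of the equivalent config; `resource_limits` is a hypothetical helper:

```bash
# Hypothetical helper: print a config capping per-task cpus, memory, and time
resource_limits() {
    # $1 = cpus, $2 = memory (e.g. 32.GB), $3 = time (e.g. 24.h)
    cat <<EOF
process {
    resourceLimits = [cpus: $1, memory: $2, time: $3]
}
EOF
}
```

Usage: `resource_limits 8 32.GB 24.h > limits.config`, then add `-c limits.config` to the run command.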

### Check available resources
```bash
# CPUs
nproc

# Memory
free -h

# Disk
df -h .
```
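For local runs, a memory cap can be derived from the machine total. A minimal sketch, assuming Linux (`/proc/meminfo`) and an arbitrary 10% headroom for the OS and Nextflow itself; `safe_memory` is a hypothetical helper:

```bash
# Hypothetical helper: print about 90% of total RAM in Nextflow's "N.GB" form
safe_memory() {
    # MemTotal is in kB; the 0.9 factor is an assumption; %d rounds down
    awk '/^MemTotal:/ { printf "%d.GB\n", $2 * 0.9 / 1024 / 1024 }' "${1:-/proc/meminfo}"
}
```

Usage: `--max_memory "$(safe_memory)"`. On HPC, size limits to the compute nodes rather than the login node.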

## Getting Help

1. Check `.nextflow.log` for error details
2. Search the nf-core Slack (join at https://nf-co.re/join)
3. Open an issue on GitHub: `https://github.com/nf-core/<pipeline>/issues`
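Before asking for help, it is worth locating the failed task directories, since each holds the task's `.command.sh`, `.command.err`, and `.exitcode`. A minimal sketch, assuming the default local `work/` layout; `failed_tasks` is a hypothetical helper:

```bash
# Hypothetical helper: print "<exit code> <task dir>" for each non-zero task
failed_tasks() {
    # Assumption: tasks live under work/ unless another directory is given
    find "${1:-work}" -name .exitcode | while IFS= read -r f; do
        code=$(cat "$f")
        [ "$code" = 0 ] || echo "$code $(dirname "$f")"
    done
}
```

Tasks killed abruptly may never write `.exitcode`, so an empty result does not rule out a failure.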
