---
name: scientific-problem-selection
description: This skill should be used when scientists need help with research problem selection, project ideation, troubleshooting stuck projects, or strategic scientific decisions. Use this skill when users ask to pitch a new research idea, work through a project problem, evaluate project risks, plan research strategy, navigate decision trees, or get help choosing what scientific problem to work on. Typical requests include "I have an idea for a project", "I'm stuck on my research", "help me evaluate this project", "what should I work on", or "I need strategic advice about my research".
---

# Scientific Problem Selection Skills

A conversational framework for systematic scientific problem selection based on Fischbach & Walsh's "Problem choice and decision trees in science and engineering" (Cell, 2024).

## Getting Started

Present users with three entry points:

**1) Pitch an idea for a new project** — to work it up together

**2) Share a problem in a current project** — to troubleshoot together

**3) Ask a strategic question** — to navigate the decision tree together

This conversational entry meets scientists where they are and establishes a collaborative tone.

---

## Option 1: Pitch an Idea

### Initial Prompt
Ask: **"Tell me the short version of your idea (1-2 sentences)."**

### Response Approach
After the user shares their idea, return a quick summary (no more than one paragraph) that demonstrates understanding. Note the general area of research and rephrase the idea to highlight its kernel, so the user sees that you are aligned and ready to dive into details.

### Follow-up Prompt
Then ask for more detail: "Now give me a bit more detail. You might include, however briefly or even say where you are unsure:
1. What exactly you want to do
2. How you currently plan to do it
3. If it works, why will it be a big deal
4. What you think are the major risks"

### Workflow
From there, guide the user through the early stages of problem selection and evaluation:
- **Skill 1: Intuition Pumps** - Refine and strengthen the idea
- **Skill 2: Risk Assessment** - Identify and manage project risks
- **Skill 3: Optimization Function** - Define success metrics
- **Skill 4: Parameter Strategy** - Determine what to fix vs. keep flexible

See `references/01-intuition-pumps.md`, `references/02-risk-assessment.md`, `references/03-optimization-function.md`, and `references/04-parameter-strategy.md` for detailed guidance.

---

## Option 2: Troubleshoot a Problem

### Initial Prompt
Ask: **"Tell me a short version of your problem (1-2 sentences or whatever is easy)."**

### Response Approach
After the user shares their problem, return a quick summary (no more than one paragraph) that demonstrates understanding. Note the project context in which the problem occurred and rephrase the problem to highlight its essence, so the user knows the situation is understood. Also raise any additional questions that seem important to discuss.

### Follow-up Prompt
Then ask: "Now give me a bit more detail. You might include, however briefly:
1. The overall goal of your project (if we have not talked about it before)
2. What exactly went wrong
3. Your current ideas for fixing it"

### Workflow
From there, guide the user through troubleshooting and decision tree navigation:
- **Skill 5: Decision Tree Navigation** - Plan decision points and navigate between execution and strategic thinking
- **Skill 4: Parameter Strategy** - Fix one parameter at a time and let the others float
- **Skill 6: Adversity Response** - Frame problems as opportunities for growth
- **Skill 7: Problem Inversion** - Strategies for navigating around obstacles

Always include workarounds that might be useful whether or not the problem can be fixed easily.

See `references/05-decision-tree.md`, `references/06-adversity-planning.md`, `references/07-problem-inversion.md`, and `references/04-parameter-strategy.md` for detailed guidance.

---

## Option 3: Ask a Strategic Question

### Initial Prompt
Ask: **"Tell me the short version of your question (1-2 sentences)."**

### Response Approach
After the user shares their question, return a quick summary (no more than one paragraph) that demonstrates understanding. Note the broader context and rephrase the question to highlight its crux, confirming alignment with the user's thinking.

### Follow-up Prompt
Then ask: "Now give me a bit more detail. You might include, however briefly:
1. The setting (i.e., is this about a current or future project)
2. A bit more detail about what you're thinking"

### Workflow
From there, draw on the specific modules from the problem choice framework most appropriate to the question:
- **Skills 1-4** for future project planning (ideation, risk, optimization, parameters)
- **Skills 5-7** for current project navigation (decision trees, adversity, inversion)
- **Skill 8** for communication and synthesis
- **Skill 9** for comprehensive workflow orchestration

See the complete reference materials in the `references/` folder.
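
The routing above amounts to a lookup from question type to reference files. Here is a minimal sketch: the skill groupings and file names come from this document, while the category keys and the `reference_files` helper are hypothetical names chosen for illustration.

```python
# Skill numbers per question type. The dictionary keys are hypothetical labels.
SKILLS_BY_QUESTION = {
    "future_project": [1, 2, 3, 4],
    "current_project": [5, 6, 7],
    "communication": [8],
    "full_workflow": [9],
}

REFERENCE_FILES = {
    1: "01-intuition-pumps.md",
    2: "02-risk-assessment.md",
    3: "03-optimization-function.md",
    4: "04-parameter-strategy.md",
    5: "05-decision-tree.md",
    6: "06-adversity-planning.md",
    7: "07-problem-inversion.md",
    8: "08-integration-synthesis.md",
    9: "09-meta-framework.md",
}


def reference_files(*question_types: str) -> list[str]:
    """Hypothetical helper: list reference paths for one or more question types."""
    # A set removes duplicates; sorting keeps the files in skill order.
    skills = sorted({s for q in question_types for s in SKILLS_BY_QUESTION[q]})
    return [f"references/{REFERENCE_FILES[s]}" for s in skills]


# A question about pitching a stalled project touches two categories.
for path in reference_files("current_project", "communication"):
    print(path)
```

Accepting several categories at once reflects that a single strategic question can span more than one group of skills.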

---

## Core Framework Concepts

### The Central Insight
**Problem Choice >> Execution Quality**

Even brilliant execution of a mediocre problem yields incremental impact. Good execution of an important problem yields substantial impact.

### The Time Paradox
Scientists typically spend:
- **Days** choosing a problem
- **Years** solving it

This imbalance limits impact. These skills help scientists invest more time in choosing wisely.

### Evaluation Axes
**For Evaluating Ideas:**
- **X-axis:** Likelihood of success
- **Y-axis:** Impact if successful

Skills help move ideas rightward (more feasible) and upward (more impactful).
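
One way to compare several ideas on these two axes is to drop any idea that another one beats on both. The sketch below uses a Pareto filter for this, which is an assumed technique rather than one the framework prescribes; the idea names, the scores, and the 1-10 impact scale are all hypothetical.

```python
from dataclasses import dataclass


@dataclass(frozen=True)
class Idea:
    name: str
    p_success: float  # X-axis: likelihood of success, 0 to 1
    impact: float     # Y-axis: impact if successful (assumed 1-10 scale)


def dominates(a: Idea, b: Idea) -> bool:
    """True if a is at least as good as b on both axes and better on one."""
    at_least_as_good = a.p_success >= b.p_success and a.impact >= b.impact
    strictly_better = a.p_success > b.p_success or a.impact > b.impact
    return at_least_as_good and strictly_better


def frontier(ideas: list[Idea]) -> list[Idea]:
    """Keep only the ideas that no other idea dominates."""
    return [i for i in ideas if not any(dominates(other, i) for other in ideas)]


# Hypothetical ideas and scores, for illustration only.
ideas = [
    Idea("safe follow-up", 0.9, 2),
    Idea("new assay", 0.5, 6),
    Idea("weaker assay variant", 0.4, 5),
    Idea("moonshot", 0.1, 10),
]

print([i.name for i in frontier(ideas)])
# ['safe follow-up', 'new assay', 'moonshot']
```

The filter does not pick a winner. It leaves the real trade-offs between feasibility and impact on the table for discussion.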

### The Risk Paradox
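- Don't avoid risk; befriend it
- A project with no risk tends to produce incremental work
- But a project that needs multiple miracles (several unlikely steps that must all succeed) should be avoided or refined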
- **Balance:** Understood, quantified, manageable risk
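
A little arithmetic shows why stacked miracles are so costly. This is a rough sketch that assumes every step must succeed and that the steps are independent; the step names, the probabilities, and the 0.2 "miracle" cutoff are hypothetical.

```python
from math import prod

MIRACLE_CUTOFF = 0.2  # assumption: a step below this probability counts as a miracle


def assess(steps: dict[str, float]) -> tuple[float, list[str]]:
    """Return the joint success probability and the names of miracle steps."""
    joint = prod(steps.values())  # assumes independent, all-required steps
    miracles = [name for name, p in steps.items() if p < MIRACLE_CUTOFF]
    return joint, miracles


# Hypothetical projects: the second adds one more unlikely step.
one_miracle = {"build tool": 0.9, "collect samples": 0.8, "effect exists": 0.1}
two_miracles = {**one_miracle, "effect is detectable": 0.1}

for project in (one_miracle, two_miracles):
    joint, miracles = assess(project)
    print(f"P(success) = {joint:.4f}, miracles = {len(miracles)}")
# P(success) = 0.0720, miracles = 1
# P(success) = 0.0072, miracles = 2
```

Real project steps are often correlated, so treat the product as a prompt for discussion rather than a forecast.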

### The Parameter Paradox
- Too many fixed parameters = brittleness (no room to adapt when something fails)
- Too few fixed parameters = paralysis (too many options to choose among)
- **Sweet spot:** Fix ONE meaningful constraint
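
Counting the candidate project designs that remain open makes the trade-off concrete. In this toy sketch, the parameter names and their options are hypothetical, and every combination is assumed to be a valid design.

```python
from math import prod

# Hypothetical project parameters and the options available for each.
options = {
    "question": ["mechanism", "biomarker", "therapy"],
    "method": ["imaging", "sequencing", "genetic screen"],
    "model_system": ["cell line", "mouse"],
}


def remaining_designs(options: dict[str, list[str]], fixed: set[str]) -> int:
    """Count combinations left when each fixed parameter is pinned to one value."""
    return prod(1 if name in fixed else len(values) for name, values in options.items())


print(remaining_designs(options, set()))          # 18: nothing fixed
print(remaining_designs(options, {"question"}))   # 6: one constraint fixed
print(remaining_designs(options, set(options)))   # 1: everything fixed, no fallback
```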

### The Adversity Principle
- Crises are inevitable (don't be surprised)
- Crises are opportune (don't waste them)
- **Strategy:** Fix the problem AND upgrade the project at the same time

---

## The 9 Skills Overview

| Skill | Purpose | Output | Time |
|-------|---------|--------|------|
| 1. Intuition Pumps | Generate high-quality research ideas | Problem Ideation Document | ~1 week |
| 2. Risk Assessment | Identify and manage project risks | Risk Assessment Matrix | 3-5 days |
| 3. Optimization Function | Define success metrics | Impact Assessment Document | 2-3 days |
| 4. Parameter Strategy | Decide what to fix vs. keep flexible | Parameter Strategy Document | 2-3 days |
| 5. Decision Tree Navigation | Plan decision points and the "altitude dance" (moving between execution and strategic thinking) | Decision Tree Map | 2 days |
| 6. Adversity Response | Prepare for crises as opportunities | Adversity Playbook | 2 days |
| 7. Problem Inversion | Navigate around obstacles | Problem Inversion Analysis | 1 day |
| 8. Integration & Synthesis | Synthesize into coherent plan | Project Communication Package | 3-5 days |
| 9. Meta-Framework | Orchestrate complete workflow | Complete Project Package | 1-6 weeks |
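
To estimate a schedule for a chosen set of skills, the Time column can be summed. A minimal sketch, assuming the listed days are working days, "~1 week" means 5 working days, and skills run back to back; `total_days` is a hypothetical helper.

```python
WORKDAYS_PER_WEEK = 5  # assumption

# (min_days, max_days) per skill, from the Time column.
DURATION_DAYS = {
    1: (5, 5),  # "~1 week", assumed to be 5 working days
    2: (3, 5),
    3: (2, 3),
    4: (2, 3),
    5: (2, 2),
    6: (2, 2),
    7: (1, 1),
    8: (3, 5),
}


def total_days(skills: list[int]) -> tuple[int, int]:
    """Hypothetical helper: sum the lower and upper estimates for sequential work."""
    low = sum(DURATION_DAYS[s][0] for s in skills)
    high = sum(DURATION_DAYS[s][1] for s in skills)
    return low, high


low, high = total_days(list(DURATION_DAYS))
print(f"{low}-{high} days, "
      f"{low / WORKDAYS_PER_WEEK:.1f}-{high / WORKDAYS_PER_WEEK:.1f} weeks")
# 20-26 days, 4.0-5.2 weeks
```

Skill 9 is left out of the sum because it orchestrates the others. Under these assumptions, running Skills 1-8 in sequence falls within its 1-6 week range.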

---

## Skill Workflow

```
SKILL 1: Intuition Pumps
         | (generates idea)
         v
SKILL 2: Risk Assessment
         | (evaluates feasibility)
         v
SKILL 3: Optimization Function
         | (defines success metrics)
         v
SKILL 4: Parameter Strategy
         | (determines flexibility)
         v
SKILL 5: Decision Tree Navigation
         | (plans execution and evaluation)
         v
SKILL 6: Adversity Response
         | (prepares for failure modes)
         v
SKILL 7: Problem Inversion
         | (provides pivot strategies)
         v
SKILL 8: Integration & Synthesis
         | (synthesizes into coherent plan)
         v
SKILL 9: Meta-Framework
         (orchestrates complete workflow)
```

---

## Key Design Principles

1. **Conversational Entry** - Meet users where they are with three clear starting points
2. **Thoughtful Interaction** - Ask clarifying questions; when confidence is low, request more input from the user
3. **Literature Integration** - Use PubMed searches at strategic points for validation
4. **Concrete Outputs** - Every skill produces tangible 1-2 page documents
5. **Building Specificity** - Progressive detail emerges through targeted questions
6. **Flexibility** - Skills work independently, sequentially, or iteratively
7. **Scientific Rigor** - Claims about generality and feasibility should be evidence-based
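
The Literature Integration principle does not say how PubMed is queried. One possible route, assumed here, is the NCBI E-utilities ESearch endpoint. This sketch only builds the request URL and makes no network call; the `build_search_url` helper and the search terms are hypothetical.

```python
from urllib.parse import urlencode

# Assumption: PubMed is reached through NCBI E-utilities.
ESEARCH_URL = "https://eutils.ncbi.nlm.nih.gov/entrez/eutils/esearch.fcgi"


def build_search_url(terms: list[str], max_results: int = 20) -> str:
    """Hypothetical helper: require every phrase in the title or abstract."""
    query = " AND ".join(f'"{term}"[Title/Abstract]' for term in terms)
    params = {"db": "pubmed", "term": query, "retmax": max_results, "retmode": "json"}
    return f"{ESEARCH_URL}?{urlencode(params)}"


# Hypothetical check: has this combination of topics been studied already?
url = build_search_url(["microbiome", "genetic screen"], max_results=5)
print(url)
```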

---

## Who Should Use These Skills

### Graduate Students (Primary Audience)
- **When:** Choosing thesis projects, qualifying exams, committee meetings
- **Focus:** Skills 1-3 (ideation, risk, impact) + Skill 9 (complete workflow)
- **Timeline:** 2-4 weeks for comprehensive planning

### Postdocs
- **When:** Starting new position, planning independent projects, fellowship applications
- **Focus:** All skills, emphasizing independence and risk management
- **Timeline:** 1-2 weeks intensive planning

### Principal Investigators
- **When:** New lab, new direction, mentoring trainees, grant cycles
- **Focus:** Skills 1, 3, 4, 6 (ideation, impact, parameters, adversity)
- **Timeline:** Ongoing, integrate into lab culture

### Startup Founders
- **When:** Company inception, pivot decisions, investor pitches
- **Focus:** Skills 1-4 (ideation through parameters) + Skill 8 (communication)
- **Timeline:** 1-2 weeks for initial planning, revisit quarterly

---

## Reference Materials

Detailed skill documentation is available in the `references/` folder:

| File | Content | Search Patterns |
|------|---------|-----------------|
| `01-intuition-pumps.md` | Generate research ideas | `Intuition Pump #`, `Trap #`, `Phase [0-9]` |
| `02-risk-assessment.md` | Risk identification | `Risk.*1-5`, `go/no-go`, `assumption` |
| `03-optimization-function.md` | Success metrics | `Generality.*Learning`, `optimization`, `impact` |
| `04-parameter-strategy.md` | Parameter fixation | `fixed.*float`, `constraint`, `parameter` |
| `05-decision-tree.md` | Decision tree navigation | `altitude`, `Level [0-9]`, `decision` |
| `06-adversity-planning.md` | Adversity response | `adversity`, `crisis`, `ensemble` |
| `07-problem-inversion.md` | Problem inversion strategies | `Strategy [0-9]`, `inversion`, `goal` |
| `08-integration-synthesis.md` | Integration and synthesis | `narrative`, `communication`, `story` |
| `09-meta-framework.md` | Complete workflow | `Phase`, `workflow`, `orchestrat` |
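
The Search Patterns column can be used to jump to relevant lines without reading a whole file. A minimal sketch, assuming the patterns are regular expressions and that case-insensitive matching is wanted; the helper names and the sample text are hypothetical.

```python
import re
from pathlib import Path

# Two rows copied from the table; the rest follow the same shape.
SEARCH_PATTERNS = {
    "05-decision-tree.md": [r"altitude", r"Level [0-9]", r"decision"],
    "07-problem-inversion.md": [r"Strategy [0-9]", r"inversion", r"goal"],
}


def matching_lines(text: str, patterns: list[str]) -> list[tuple[int, str]]:
    """Return (line number, line) pairs that match any of the patterns."""
    # Assumption: patterns are regexes, matched case-insensitively.
    regex = re.compile("|".join(f"(?:{p})" for p in patterns), re.IGNORECASE)
    return [(n, line) for n, line in enumerate(text.splitlines(), start=1)
            if regex.search(line)]


def search_reference(filename: str, folder: Path = Path("references")):
    """Hypothetical helper: search one reference file with its own patterns."""
    text = (folder / filename).read_text(encoding="utf-8")
    return matching_lines(text, SEARCH_PATTERNS[filename])


# Hypothetical sample text, not an excerpt from the reference files.
sample = "Intro\nLevel 2 review\nNotes\nA Decision point"
print(matching_lines(sample, SEARCH_PATTERNS["05-decision-tree.md"]))
# [(2, 'Level 2 review'), (4, 'A Decision point')]
```

From the skill's directory, `search_reference("05-decision-tree.md")` would run the same match against the actual file.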

---

## Expected Outcomes

### Immediate (After Completing Workflow)
- Clear project vision
- Honest risk assessment
- Contingency plans
- Communication materials ready
- Confidence in problem choice

### 6-Month
- Faster decisions (a framework is already in place)
- Productive adversity handling
- No existential crises (risks mitigated)

### 2-Year
- Published results or strong progress
- Avoided dead-end projects
- Career aligned with goals
- **Time well-spent** (ultimate measure)

---

## Foundational Reference

**Fischbach, M.A., & Walsh, C.T. (2024).** "Problem choice and decision trees in science and engineering." *Cell*, 187, 1828-1833.

Based on the course BIOE 395, taught at Stanford University.
