# SKILL: Intuition Pumps for Scientific Problem Ideation

## Overview
This skill helps scientists generate high-quality research ideas by providing systematic prompts ("intuition pumps") and identifying common ideation traps. It builds on the observation that most biological and chemical science projects involve **perturbing a system, measuring it, and analyzing the data**, and it guides users through structured ideation before they commit years of their career to a project.

## Core Framework

### The Three Pillars of Scientific Work
Research advances generally fall into one of three categories, each with two dimensions (logic and technology):

**PERTURBATION**
- *Logic*: Novel ways to manipulate biological systems (e.g., using CRISPR for deep mutational scanning)
- *Technology*: New tools for manipulation (e.g., developing base editors, creating whole-genome CRISPR libraries)

**MEASUREMENT**
- *Logic*: Novel applications of existing measurement tools (e.g., using tissue clearing to study liver fibrosis)
- *Technology*: New measurement capabilities (e.g., developing tissue-clearing techniques, super-resolution microscopy)

**THEORY/COMPUTATION**
- *Logic*: Using computational tools to make discoveries (e.g., applying AlphaFold to identify protein functions)
- *Technology*: Building new algorithms or models (e.g., developing machine learning architectures for biological data)

Knowing which of these six pillar-dimension combinations resonates with the user helps identify their niche and guide ideation.
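
One rough way to surface that niche is to tag the user's past projects by pillar and dimension and see where they cluster. A minimal sketch, in which the `past_projects` list is hypothetical and the most frequent cell is assumed to be a reasonable proxy for the user's niche:

```python
from collections import Counter
from itertools import product

PILLARS = ("perturbation", "measurement", "theory/computation")
DIMENSIONS = ("logic", "technology")

# Hypothetical input: one (pillar, dimension) tag per past project.
past_projects = [
    ("measurement", "technology"),
    ("measurement", "technology"),
    ("perturbation", "logic"),
]

tally = Counter(past_projects)
# Include all six cells so that unexplored ones show up with a count of 0.
grid = {cell: tally[cell] for cell in product(PILLARS, DIMENSIONS)}

# Assumption: the most frequent cell approximates the user's niche.
niche = max(grid, key=grid.get)
unexplored = [cell for cell, count in grid.items() if count == 0]
print(niche)  # ('measurement', 'technology')
```

The empty cells are worth discussing too, since they may point to directions the user has not yet considered.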

## The Skill Workflow

### Phase 1: Initial Discovery Questions (5-10 minutes)

Before diving into intuition pumps, Claude should gather context by asking the user:

1. **What is the user's general research area or field?** (e.g., immunology, synthetic biology, neuroscience, protein engineering)

2. **What excites the user most about science?**
   - Building new tools/technologies?
   - Discovering fundamental principles?
   - Solving practical problems?
   - Understanding dynamic processes?

3. **What are the user's existing strengths?** (Select all that apply)
   - Specific techniques (please list)
   - Computational skills
   - Access to unique systems/models
   - Domain expertise in a particular area

4. **Current constraints:**
   - Time horizon for this project? (months/years)
   - Resources available?
   - Must it connect to existing work, or can the user start fresh?

5. **On a scale of 1-5, how would the user rate their current idea?**
   - Likelihood of success: 1 (very risky) to 5 (highly feasible)
   - Potential impact: 1 (incremental) to 5 (transformative)

### Phase 2: Applying Intuition Pumps

Based on the user's responses, Claude should guide them through relevant intuition pumps from this list:

#### Intuition Pump #1: Make It Systematic
**Prompt:** Take any one-off perturbation or measurement and make it systematic.

**Examples:**
- Instead of mutating one enzyme, measure kinetic parameters across an entire enzyme family
- Instead of making one CRISPR mutant, run a genome-wide screen with a transcriptomic readout
- Instead of imaging one condition, image thousands of conditions at high throughput

**Prompt for User:** What one-off experiment in your field could become a systematic survey?
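
Writing out the full design shows quickly whether the systematic version is tractable. A minimal sketch for the enzyme-family example, in which the enzyme names, substrates, concentrations, replicate count, and 96-well format are all hypothetical:

```python
from itertools import product
from math import ceil

# Hypothetical factor levels; replace with the user's own.
enzymes = ["homolog_A", "homolog_B", "homolog_C"]
substrates = ["S1", "S2"]
concentrations_um = [1, 10, 100, 1000]
replicates = [1, 2, 3]

# Full factorial design: one row per combination of factor levels.
design = [
    {"enzyme": e, "substrate": s, "conc_um": c, "replicate": r}
    for e, s, c, r in product(enzymes, substrates, concentrations_um, replicates)
]

# Assumption: one reaction per well on 96-well plates, controls not counted.
plates = ceil(len(design) / 96)
print(len(design), plates)  # 72 1
```

The row count is the product of the factor sizes, so each added factor multiplies the workload rather than adding to it.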

#### Intuition Pump #2: Identify Technology Limitations
**Prompt:** What are the fundamental limitations of technologies you use? These limitations are opportunities.

**Examples:**
- Conventional light microscopy can't resolve features below the diffraction limit → develop super-resolution microscopy
- Chemical DNA synthesis yields short fragments, not complete genomes → develop assembly methods
- Genetic screens have precise inputs but imprecise outputs → develop high-dimensional readouts
- We knock out single genes, but gene networks are complex → develop combinatorial perturbation methods

**Prompt for User:** What technology limitation frustrates you most? How might you turn that limitation into an opportunity?
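
Putting a number on a limitation shows how large a gap a new method must close. A back-of-the-envelope sketch for two of the examples, using the Abbe lateral resolution limit and a count of gene combinations; the 500 nm wavelength, numerical aperture of 1.4, and 20,000-gene genome are illustrative assumptions:

```python
from math import comb


def abbe_limit_nm(wavelength_nm: float, numerical_aperture: float) -> float:
    """Abbe lateral resolution limit, d = wavelength / (2 * NA)."""
    return wavelength_nm / (2 * numerical_aperture)


# Assumed values: green light and a high-NA oil-immersion objective.
resolution = abbe_limit_nm(500, 1.4)
print(round(resolution))  # 179

# Assumed round figure for the number of protein-coding genes.
n_genes = 20_000
# Number of distinct single, double, and triple knockouts.
knockouts = {k: comb(n_genes, k) for k in (1, 2, 3)}
print(knockouts[2])  # 199990000
```

Under these assumptions, exhaustive pairwise knockouts already need about 200 million perturbations, which suggests that combinatorial methods must sample or prioritize rather than enumerate.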

#### Intuition Pump #3: The "I Can't Imagine" Test
**Prompt:** I can't imagine a future in which we don't have ____, but it doesn't exist yet.

**Examples:**
- The ability to design highly efficient enzymes the way we design other proteins
- The ability to deliver genome editing payloads to any cell type in vivo
- 3D tomographic imaging of live cells at molecular resolution
- Proteome-scale protein sequencing with the throughput of RNA-seq

**Prompt for User:** What capability seems inevitable but doesn't exist yet in your field?

#### Intuition Pump #4: Static vs. Dynamic Understanding
**Prompt:** We understand biological "parts lists" but rarely understand dynamic processes.

**Key Insight:** Most observations capture a single timepoint after a single perturbation. But biological systems are dynamic, like people flowing through Grand Central Station or money moving through financial systems.

**Examples:**
- Understanding growth factor signaling step by step, the way we understand what happens when a key starts a car engine
- Building time-resolved cell atlases with lineage tracing across all of development
- Following metabolite flux through pathways in real time

**Prompt for User:** What dynamic process in your field do we observe as static snapshots? How might you capture the full temporal or spatial dynamics?
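
A toy model shows what a snapshot can hide. The sketch below assumes a molecular pool with constant synthesis and first-order degradation; the rate constants are hypothetical and chosen so that both pools have the same steady-state level:

```python
from math import exp


def steady_state(k_syn: float, k_deg: float) -> float:
    """Level at which synthesis balances degradation: k_syn = k_deg * x."""
    return k_syn / k_deg


def level_after_shutoff(k_syn: float, k_deg: float, hours: float) -> float:
    """Exponential decay from steady state once synthesis is blocked."""
    return steady_state(k_syn, k_deg) * exp(-k_deg * hours)


# Hypothetical (synthesis per hour, degradation per hour) pairs.
pools = {"fast": (100.0, 1.0), "slow": (1.0, 0.01)}

for name, (k_syn, k_deg) in pools.items():
    before = steady_state(k_syn, k_deg)
    after = level_after_shutoff(k_syn, k_deg, hours=2)
    print(f"{name}: {before:.1f} -> {after:.1f}")
# fast: 100.0 -> 13.5
# slow: 100.0 -> 98.0
```

A single abundance measurement cannot tell these pools apart, even though their flux differs 100-fold; a time course after a perturbation can.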

#### Intuition Pump #5: Pick a New Axis
**Prompt:** We almost always use time as the x-axis for dynamic processes. What other coordinate could you use?

**Example:** Instead of time, order cells by markers of infection progression, so that asynchronously infected cells can be compared at the same stage

**Prompt for User:** What non-temporal coordinate could reveal new biology in your system?
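
The infection example can be sketched as a simple re-indexing. This assumes each cell has a progression marker that rises monotonically with infection stage; the measurements are made-up values for illustration only:

```python
from statistics import mean


def profile_along_axis(cells, n_bins):
    """Sort cells by marker, split into bins, and average the response per bin."""
    ordered = sorted(cells)  # tuples sort by their first element, the marker
    edges = [len(ordered) * i // n_bins for i in range(n_bins + 1)]
    return [
        mean(response for _, response in ordered[lo:hi])
        for lo, hi in zip(edges, edges[1:])
    ]


# Hypothetical (progression marker, host response) pairs from ONE timepoint.
cells = [(0.9, 8.0), (0.1, 1.0), (0.5, 5.0), (0.2, 2.0), (0.8, 9.0), (0.4, 4.0)]

profile = profile_along_axis(cells, n_bins=3)
print(profile)  # [1.5, 4.5, 8.5]
```

Averaging over the timepoint would collapse these cells into one number; the new axis turns their asynchrony into an early-to-late trajectory. The result is only as reliable as the monotonicity assumption about the marker.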

#### Intuition Pump #6: Create a Technology Platform
**Prompt:** Instead of answering one question, could you build a platform that enables many questions?

**Examples:**
- Antibodies for intracellular targets (not just extracellular)
- AI that predicts perturbations needed to reach desired cell states
- Universal genome delivery vehicles

**Prompt for User:** What platform would transform how your field asks questions?

#### Intuition Pump #7: Dogs That Don't Bark
**Prompt:** Why doesn't something exist or occur? Absence can be as informative as presence.

**Examples:**
- Why are there no Gram-negative bacteria on human skin?
- Why do some catalytically inactive enzymes persist through evolution?
- Why don't certain cell types exist in certain tissues?

**Prompt for User:** What absence puzzles you in your field?

### Phase 3: Avoiding Common Traps

After generating ideas, Claude should help the user evaluate them critically against the most common traps:

#### Trap #1: The Truffle Hound
**Warning:** Don't become so specialized in one system or technique that you stop asking biologically important questions.

**Bad:** "What is the role of p190 RhoGAP in wing development?"  
**Better:** "How do signaling pathways and cytoskeleton coordinate to control wing development?"

**Self-Check:** Is the question driven by biological curiosity or by what the user is technically capable of?

#### Trap #2: Applying an Existing Tool to a New System
**Warning:** "Let's use CRISPR in my organism" can be valuable but risks crowding and incrementalism.

**When It Works:** The user is enabling a field that truly needs this capability  
**When It Fails:** The tool is already widely applied; the contribution will be incremental

**Self-Check:** Will this tool application open new biological questions, or just extend existing observations? Claude should help the user evaluate this honestly.

#### Trap #3: Jumping on the First Idea
**Warning:** Don't treat ideas with reverence instead of skepticism. Confirmation bias sets in quickly.

**Better Approach:** Users should treat new ideas like leeches trying to steal their time: look for the warts, develop several ideas in parallel, and comparison shop.

**Self-Check:** Has the user critically evaluated at least 3-5 alternative approaches?
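
One way to comparison shop is to reuse the Phase 1 ratings and discard any idea that another idea matches or beats on both axes (a Pareto filter, which is a suggestion here rather than part of the framework). A minimal sketch with hypothetical ideas and ratings:

```python
def pareto_front(ideas):
    """Keep ideas that no other idea dominates on (success, impact)."""

    def dominates(a, b):
        # a is at least as good on both axes and strictly better on one.
        return a[0] >= b[0] and a[1] >= b[1] and a != b

    return [
        name
        for name, score in ideas.items()
        if not any(dominates(other, score) for other in ideas.values())
    ]


# Hypothetical (likelihood of success, potential impact) ratings, each 1-5.
ideas = {"A": (5, 1), "B": (3, 4), "C": (2, 3), "D": (1, 5)}

shortlist = pareto_front(ideas)
print(shortlist)  # ['A', 'B', 'D']
```

The filter drops only C, which B beats on both axes. Choosing among the survivors still depends on the user's risk tolerance.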

#### Trap #4: Too Many Fixed Parameters
**Warning:** Fixing too many parameters at the outset creates a poor technique-application match.

**Example of Over-Constraining:** "I will use spatial transcriptomics to study antigen-presenting cell and T cell interactions in the tumor microenvironment."
- This fixes three parameters: technique (spatial transcriptomics), cell types, and biological context
- If the assumption behind any one of them fails, the whole project fails

**Self-Check:** Has the user fixed more than 2 parameters before starting?
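
A rough calculation shows why fixed parameters compound risk. Assume, as a simplification, that each of $n$ fixed choices turns out to be workable independently with probability $p_i$; the value 0.7 below is purely illustrative:

$$
P(\text{all fixed choices hold}) = \prod_{i=1}^{n} p_i, \qquad 0.7^{3} = 0.343
$$

Under these assumptions, three individually reasonable choices all hold only about one time in three, versus 70% of the time for a single fixed choice. A floating parameter can be swapped when it fails, so it does not have to be right at the outset.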

#### Trap #5: Too Few Fixed Parameters
**Warning:** "I want to do impactful work in cell engineering" → paralysis

**Resolution:** Constraints engender creativity. Fix ONE parameter at a time and let creativity flow.

**Self-Check:** Does the user have at least one concrete constraint to work with?
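
Taken together, the self-checks for Traps #4 and #5 describe a window of one to two fixed parameters. A minimal sketch of that check; the parameter names and the use of `None` for a floating parameter are conventions assumed here:

```python
def constraint_check(parameters):
    """Classify an idea by how many parameters are fixed (None = floating)."""
    n_fixed = sum(value is not None for value in parameters.values())
    if n_fixed == 0:
        return "too few fixed (Trap #5)"
    if n_fixed > 2:
        return "too many fixed (Trap #4)"
    return "ok"


# Hypothetical encoding of the Trap #4 example.
idea = {
    "technique": "spatial transcriptomics",
    "cell_types": "antigen-presenting cells and T cells",
    "context": "tumor microenvironment",
}
print(constraint_check(idea))  # too many fixed (Trap #4)

# Let the technique float and check again.
print(constraint_check({**idea, "technique": None}))  # ok
```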

### Phase 4: Literature Integration

To check that the idea is appropriately scoped and not already thoroughly explored, Claude should ask:

1. **What are 2-3 key questions or gaps the idea addresses?**

2. **What should be searched in PubMed to:**
   - Understand the current state of the field?
   - Identify related approaches?
   - Find empirical knowledge from adjacent domains that could inform the approach?

Claude should use PubMed to:
- Assess how general or specific the problem is
- Identify relevant methodological advances
- Find analogous systems or approaches in other fields
- Determine the degree of competition
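
One crude proxy for competition is the number of PubMed records per year that match a query. A minimal sketch using the NCBI E-utilities ESearch endpoint, assuming direct HTTP access is available (a dedicated PubMed tool, if present, serves the same purpose); the helper names and the query are hypothetical:

```python
import json
import time
from urllib.parse import urlencode
from urllib.request import urlopen

ESEARCH = "https://eutils.ncbi.nlm.nih.gov/entrez/eutils/esearch.fcgi"


def build_count_url(term: str, year: int) -> str:
    """ESearch URL restricted to one publication year, returning no IDs."""
    params = {
        "db": "pubmed",
        "term": term,
        "datetype": "pdat",  # filter on publication date
        "mindate": year,
        "maxdate": year,
        "retmax": 0,  # only the total count is needed
        "retmode": "json",
    }
    return f"{ESEARCH}?{urlencode(params)}"


def parse_count(payload) -> int:
    """Extract the hit count, which ESearch reports as a string."""
    return int(json.loads(payload)["esearchresult"]["count"])


def counts_by_year(term: str, years) -> dict:
    """Query each year in turn (requires network access)."""
    counts = {}
    for year in years:
        with urlopen(build_count_url(term, year), timeout=30) as response:
            counts[year] = parse_count(response.read())
        time.sleep(0.4)  # stay under 3 requests per second without an API key
    return counts


# Hypothetical query; building the URL makes no network call.
url = build_count_url("tissue clearing AND liver fibrosis", 2023)
```

Calling `counts_by_year("tissue clearing AND liver fibrosis", range(2019, 2024))` would give a five-year trend. Counts depend heavily on query wording, so they should prompt reading rather than replace it.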

### Phase 5: Idea Refinement and Output

After working through intuition pumps, avoiding traps, and reviewing literature, Claude should help the user:

1. **Crystallize the Idea:**
   - Biological question
   - Technical approach (perturbation, measurement, or theory/computation; logic or technology)
   - What's novel about this angle?

2. **Articulate Fixed vs. Floating Parameters:**
   - What MUST remain constant in the approach?
   - What can be flexible if obstacles arise?

3. **Identify Key Assumptions:**
   - What must be true for this to work?
   - Which assumptions are about biology vs. technology capabilities?

4. **Sketch Alternative Paths:**
   - If the primary approach fails, what's Plan B?
   - Can the project be designed to yield a useful result whichever way the key experiments turn out?

## Output Deliverable

At the end of this skill, Claude should produce a **2-page Problem Ideation Document** containing:

### Page 1: Core Idea
- **Title:** Concise project name
- **The Question:** What biological question is being asked?
- **The Approach:** How will it be answered? (Specify perturbation, measurement, or theory/computation; logic or technology)
- **What's Novel:** The unique angle
- **Why It Matters:** Potential impact (generality × learning, or technology development)
- **Intuition Pump(s) Used:** Which pump(s) prompted this idea

### Page 2: Critical Analysis
- **Fixed vs. Floating Parameters:**
  - Fixed: What must stay constant
  - Floating: What can adapt

- **Key Assumptions & Risk Assessment:**
  - Biological assumptions (risk level from 1 = low to 5 = high)
  - Technical assumptions (risk level from 1 = low to 5 = high)

- **Traps Avoided:** Which pitfalls were avoided, and how?

- **Alternative Approaches:** Plan B and Plan C

- **Literature Context:**
  - 3-5 key papers that inform or relate to this work
  - Degree of competition (low/medium/high)
  - The user's edge/advantage

- **Next Steps:** First 3 concrete experiments or analyses
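
One plausible way to link the risk assessment to the next steps is to test the riskiest assumptions first, breaking ties by how quickly each can be tested. A minimal sketch, assuming 5 means highest risk; the `weeks_to_test` field, the ordering rule, and the example assumptions are hypothetical additions:

```python
from dataclasses import dataclass


@dataclass(frozen=True)
class Assumption:
    text: str
    kind: str  # "biological" or "technical"
    risk: int  # assumed scale: 1 (low) to 5 (high)
    weeks_to_test: int  # hypothetical tie-breaker


def next_steps(assumptions, n=3):
    """Return the n assumptions to test first: highest risk, then fastest."""
    ranked = sorted(assumptions, key=lambda a: (-a.risk, a.weeks_to_test))
    return [a.text for a in ranked[:n]]


# Hypothetical entries for illustration.
assumptions = [
    Assumption("Reagents are available", "technical", 1, 1),
    Assumption("Phenotype exists in vivo", "biological", 4, 12),
    Assumption("Assay is sensitive enough", "technical", 4, 3),
    Assumption("Effect is cell-autonomous", "biological", 3, 6),
]

steps = next_steps(assumptions)
print(steps[0])  # Assay is sensitive enough
```

Ordering this way means a fatal flaw is more likely to surface early, when switching to Plan B is still cheap.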

## Key Principles to Remember

1. **Reversal of Polarity:** Treat ideas with skepticism, not reverence. Look for flaws before falling in love.

2. **Comparison Shopping:** Develop multiple ideas in parallel. The act of comparison improves decision-making.

3. **Fix One Parameter at a Time:** Constraints engender creativity, but too many constraints stifle it.

4. **Think in Ensembles:** The user is picking a family of possible projects, not a single path. Flexibility is essential.

5. **Balance Logic and Technology:** Novel biology can come from new tools OR clever application of existing tools.

6. **Systematic Over One-Off:** High-throughput and systematic approaches often reveal more than single observations.

7. **Dynamic Over Static:** Biological systems are dynamic. How can the process be captured rather than a snapshot of it?

## Getting Started

When the user is ready, Claude should guide them through the Phase 1 questions to begin the systematic ideation process. The key message: spending extra time on problem choice is the highest-leverage activity in science. A well-chosen problem executed reasonably well will have more impact than a mediocre problem executed brilliantly.

---

*This skill is based on the problem choice framework developed by Michael A. Fischbach and Christopher T. Walsh, as described in "Problem choice and decision trees in science and engineering" (Cell, 2024).*
