# SKILL 2: Risk Assessment and Assumption Analysis

## Overview
This skill helps scientists systematically identify, quantify, and manage project risk through rigorous assumption analysis. The goal is not to eliminate risk (risk-free projects tend to be incremental) but to name it, quantify it, and steadily chip away at it. This skill builds directly on the Problem Ideation Document from Skill 1.

## Core Principle

**"Don't avoid risk; befriend it."**

The most important concept in problem choice is the two-axis evaluation:
- **X-axis:** Likelihood of success
- **Y-axis:** Impact if successful

This skill focuses on the X-axis, using systematic risk analysis to help users move their project rightward, toward a higher likelihood of success.

## Why This Matters

A project is in trouble if a high-risk assumption won't read out for >2 years. One that requires multiple miracles (several unlikely assumptions all turning out to be true) should be avoided or refined. The human tendency is to stay in a safe local space, work laterally, and put off facing existential risks, like an ostrich burying its head in the sand. This skill helps users face risk head-on.
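
A short calculation shows why miracles compound. This is a sketch, assuming the project needs all $n$ assumptions to hold and that they are independent; the symbol $p_i$ (confidence that assumption $i$ holds) and the 25% figure are illustrative choices, not measured values.

$$
P(\text{success}) = \prod_{i=1}^{n} p_i, \qquad \text{e.g. } 0.25 \times 0.25 \times 0.25 \approx 0.016
$$

Under these assumptions, three bets that each have a 1-in-4 chance leave the whole project with a 1-in-64 chance.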

## The Skill Workflow

### Phase 1: Extract Project Assumptions (10-15 minutes)

First, Claude should gather information about the user's project from Skill 1:

1. **Project Summary** (from Skill 1):
   - The biological question
   - The technical approach
   - What's novel about it

2. **Project Horizon:**
   - How long is this project expected to take? (months/years)
   - What is the user's role? (graduate student, postdoc, PI, startup founder)

3. **Initial Risk Sense:**
   - What keeps the user up at night about this project?
   - What's the scariest assumption?

### Phase 2: Comprehensive Assumption Listing

Claude should work with the user to list EVERY assumption the project makes from inception through conclusion. Assumptions fall into two categories:

#### Type A: Assumptions About Biological Reality
These are facts about the world that either are or aren't true. They won't change during the project.

**Examples:**
- New cell types exist beyond what's currently known
- A particular gene regulates the process being studied
- Two proteins physically interact
- A pathway functions in the organism of interest
- The biological effect size is detectable

#### Type B: Assumptions About Technical Capability
These are about whether technology can do what's needed. These CAN change during the project as methods improve.

**Examples:**
- A specific cell type can be isolated
- Sequencing will generate high-quality data
- An assay has sufficient throughput
- Computational analysis can distinguish signal from noise
- Gene editing will work in the system

**Claude should ask:**
1. What must be true about the biology for this to work?
2. What must the technology be able to do?
3. What about the experimental design—what assumptions are built in?
4. What about the analysis—can it deliver what's needed?
5. If everything works, can the findings be validated?
6. Will the findings be interpretable and meaningful?

### Phase 3: Risk Scoring (The Assumption Analysis Table)

For each assumption, Claude should help the user assign two scores:

#### Risk Level (1-5 scale):
- **1** = Very likely to be true/work (>90% confidence)
- **2** = Likely (70-90% confidence)
- **3** = Uncertain (40-70% confidence)
- **4** = Unlikely (10-40% confidence)
- **5** = Very unlikely (<10% confidence)
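
The scale can be written as a small lookup so that scores stay consistent across a table. This is a minimal sketch; the function name `risk_level` is hypothetical, and because the bands share their 70% and 40% edges, it assumes a tie goes to the riskier level.

```python
def risk_level(confidence: float) -> int:
    """Hypothetical helper: map confidence (0-1) to the 1-5 risk scale."""
    if not 0.0 <= confidence <= 1.0:
        raise ValueError("confidence must be between 0 and 1")
    if confidence > 0.9:
        return 1
    if confidence > 0.7:  # assumption: exactly 70% falls to level 3
        return 2
    if confidence > 0.4:  # assumption: exactly 40% falls to level 4
        return 3
    if confidence >= 0.1:  # level 5 is strictly below 10%
        return 4
    return 5


print(risk_level(0.55))  # 3
```

Rounding ties toward the riskier level errs on the side of caution when a user is unsure.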

#### Time to Test (months):
How long before the user will know if this assumption is valid?

**Critical Rules:**
1. Be brutally honest: look for evidence that the assumption is WRONG, not that it is right
2. Distinguish between biological and technical assumptions
3. Consider whether technical assumptions might improve over time
4. Note which assumptions depend on earlier assumptions succeeding
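
Dependencies change the time to test, because an assumption cannot read out before its prerequisites do. One way to account for this is sketched below, assuming each test starts as soon as all of its prerequisites finish; the function name, step names, and durations are hypothetical.

```python
from graphlib import TopologicalSorter  # Python 3.9+


def readout_months(
    duration: dict[str, int], depends_on: dict[str, set[str]]
) -> dict[str, int]:
    """Hypothetical helper: earliest month each assumption can read out."""
    graph = {name: depends_on.get(name, set()) for name in duration}
    finish: dict[str, int] = {}
    # static_order yields every prerequisite before the step that needs it
    for name in TopologicalSorter(graph).static_order():
        # assumption: a test starts once its slowest prerequisite finishes
        start = max((finish[dep] for dep in graph[name]), default=0)
        finish[name] = start + duration[name]
    return finish


# Hypothetical steps and durations in months
duration = {"isolate": 4, "sequence": 3, "analyze": 2, "validate": 12}
depends_on = {
    "sequence": {"isolate"},
    "analyze": {"sequence"},
    "validate": {"analyze"},
}
print(readout_months(duration, depends_on)["validate"])  # 21
```

Here a 12-month validation experiment does not read out until month 21, which is the number that belongs in the table.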

### Phase 4: Risk Profile Evaluation

Once the complete table is ready, Claude should analyze the risk profile:

#### Red Flags to Identify:
1. **The Late High-Risk Problem:** Risk level 4-5 assumption that won't read out until >18 months
2. **The Multiple Miracles:** More than 2-3 assumptions with risk level 4-5
3. **The Dependency Chain:** High-risk assumptions stacked in sequence
4. **The Ostrich Pattern:** Starting with low-risk work while avoiding the high-risk tests

#### Green Lights:
1. **Early Go/No-Go:** Highest-risk assumption testable in <6 months
2. **Multiple Candidates:** Project can succeed with several different outcomes
3. **Graceful Degradation:** If assumption X fails, assumption Y provides an alternative path
4. **Risk Distribution:** High-risk assumptions balanced across timeline

**Rule of Thumb:** If you have a risk level 5 assumption three years out, pick another project.
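
The red flags and the rule of thumb can be checked mechanically once the table exists. This is a rough sketch with hypothetical names and rows. The cutoff of 3 high-risk assumptions follows the Warning Signs section; treating a chain as a direct high-risk-on-high-risk dependency, and the ostrich pattern as "every low-risk test reads out before any high-risk one", are simplifying assumptions.

```python
from dataclasses import dataclass


@dataclass(frozen=True)
class Assumption:
    """Hypothetical record for one row of the assumption table."""
    name: str
    risk: int  # 1-5 scale
    months: float  # time until the assumption reads out
    depends_on: tuple[str, ...] = ()


def red_flags(table: list[Assumption], max_miracles: int = 3) -> list[str]:
    high = {a.name: a for a in table if a.risk >= 4}
    low = [a for a in table if a.risk < 4]
    flags = []
    if any(a.months > 18 for a in high.values()):
        flags.append("late high-risk")
    if len(high) > max_miracles:
        flags.append("multiple miracles")
    # assumption: only direct dependencies between high-risk rows count
    if any(dep in high for a in high.values() for dep in a.depends_on):
        flags.append("dependency chain")
    # assumption: ostrich = all low-risk rows read out before any high-risk row
    if high and low:
        if min(a.months for a in high.values()) > max(a.months for a in low):
            flags.append("ostrich pattern")
    if any(a.risk == 5 and a.months >= 36 for a in table):
        flags.append("pick another project")
    return flags


# Hypothetical table
table = [
    Assumption("cells can be isolated", 2, 4),
    Assumption("new cell type exists", 4, 12, ("cells can be isolated",)),
    Assumption("knockout has a phenotype", 5, 30, ("new cell type exists",)),
]
print(red_flags(table))
# ['late high-risk', 'dependency chain', 'ostrich pattern']
```

A check like this is a prompt for discussion; an empty list does not mean the scores themselves were honest.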

### Phase 5: Risk Mitigation Strategies

For each high-risk assumption (level 4-5), Claude should help develop mitigation strategies:

#### Strategy 1: Move High-Risk Tests Earlier
**Question:** Can a quicker, cruder test be designed that answers most of what's needed?

**Example:** Instead of waiting 2 years to validate that a new cell type exists, consider:
- Using existing markers as a proxy
- Testing in a simpler model system first
- Using computational predictions to increase confidence
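
An imperfect proxy can still move a risk score substantially. A minimal sketch using Bayes' rule, assuming the proxy gives a positive or negative result with known sensitivity and specificity; the function name and all numbers are hypothetical.

```python
def update_confidence(
    prior: float, sensitivity: float, specificity: float, positive: bool
) -> float:
    """Hypothetical helper: confidence in the assumption after a proxy test."""
    if positive:
        if_true, if_false = sensitivity, 1 - specificity
    else:
        if_true, if_false = 1 - sensitivity, specificity
    # Bayes' rule: weight each scenario by how well it explains the result
    support = prior * if_true
    return support / (support + (1 - prior) * if_false)


# Assumed inputs: 25% prior (risk 4), proxy that is right 80% of the time
after_positive = update_confidence(0.25, 0.8, 0.8, positive=True)
after_negative = update_confidence(0.25, 0.8, 0.8, positive=False)
print(f"{after_positive:.2f} {after_negative:.2f}")  # 0.57 0.08
```

With these inputs the crude test moves a risk 4 assumption to risk 3 if positive and to risk 5 if negative, and either result informs the decision.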

#### Strategy 2: Multiple Candidates Approach
**Question:** Can multiple candidates be tested in parallel to increase likelihood of success?

**Examples:**
- Instead of testing one kinase, test a panel of 10 kinases
- Instead of building one engineered organism, build and test a library
- Instead of pursuing one therapeutic target, pursue 3 related targets
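
The gain from parallel candidates can be estimated as the chance that at least one works. This sketch assumes candidates succeed independently with equal probability, given a shared premise that all of them rely on; the names and probabilities are hypothetical.

```python
def p_any_success(p: float, n: int, shared_premise: float = 1.0) -> float:
    """Hypothetical helper: chance that at least one of n candidates works."""
    # assumption: candidates are independent once the shared premise holds
    all_fail = (1 - p) ** n
    return shared_premise * (1 - all_fail)


# Assumed 20% success rate per candidate
print(f"{p_any_success(0.2, 1):.2f}")        # 0.20
print(f"{p_any_success(0.2, 10):.2f}")       # 0.89
print(f"{p_any_success(0.2, 10, 0.5):.2f}")  # 0.45
```

The last line shows the limit of the strategy: no number of candidates can raise the odds above the confidence in the premise they share.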

#### Strategy 3: Reframe the Question
**Question:** Can the project scope be adjusted to reduce critical assumptions while maintaining impact?

**Example from lecture:**
- **Original:** Identify NEW enteroendocrine cell types (high risk: they may not exist)
- **Reframed:** Better characterize KNOWN but incompletely understood cell types (lower risk)

#### Strategy 4: Change the System
**Question:** Is there a different biological system with similar scientific value but lower technical risk?

**Example from lecture:**
- **Original:** Intestinal epithelium (hard to manipulate genetically)
- **Alternative:** Liver (easier genetic manipulation options exist)

#### Strategy 5: Add Complementary Approaches
**Question:** Can a parallel approach be added that de-risks the main assumption?

**Example from lecture:**
- Add spatial transcriptomics to scRNA-seq
- This provides biogeographic context and validates cell type existence earlier

### Phase 6: Go/No-Go Experiment Design

For the top 3 highest-risk assumptions, Claude should help design the critical go/no-go experiments:

**For each, specify:**
1. **The Question:** Exactly what is being tested?
2. **The Experiment:** Most direct test possible (even if crude)
3. **Success Criteria:** What result means "go"?
4. **Failure Response:** What result means "pivot" or "stop"?
5. **Timeline:** How soon can this be run?
6. **Resources:** What is needed?

**Key Principle:** Cut right to the critical go/no-go experiment. Don't just start with easy stuff—the risk points aren't going away.
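
One way to keep the criteria honest is to record all six items before the experiment runs. A minimal sketch, assuming the result reduces to a single number where higher is better; the class, thresholds, and example experiment are hypothetical.

```python
from dataclasses import dataclass


@dataclass(frozen=True)  # frozen: reassigning a field later raises an error
class GoNoGo:
    """Hypothetical record covering the six items of a go/no-go design."""
    question: str
    experiment: str
    go_at: float  # success criterion: results at or above this mean "go"
    stop_below: float  # failure response: results below this mean "stop"
    months: float
    resources: str

    def decide(self, result: float) -> str:
        if result >= self.go_at:
            return "go"
        if result < self.stop_below:
            return "stop"
        return "pivot"  # assumption: the middle zone calls for a new approach


editing_test = GoNoGo(
    question="Does gene editing work in this system?",
    experiment="Pilot edit at one locus; measure fraction of edited cells",
    go_at=0.30,
    stop_below=0.05,
    months=2,
    resources="One cell batch, one sequencing run",
)
print(editing_test.decide(0.12))  # pivot
```

Fixing the thresholds in advance makes it harder to rationalize a weak result as a "go".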

### Phase 7: Literature Validation

Claude should search PubMed to help calibrate risk assessments:

**Search for:**
1. **Precedents:** Has anyone done something similar? (Reduces technical risk)
2. **Biological Evidence:** What's known about the system? (Informs biological risk)
3. **Technical Benchmarks:** How well do the methods work in practice?
4. **Adjacent Successes:** Has anyone solved related problems?
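
If no PubMed tool is available, one option is NCBI's public E-utilities `esearch` endpoint. A minimal sketch, assuming direct HTTP access; the helper names and search terms are hypothetical, and only calling `search` touches the network.

```python
import json
from urllib.parse import urlencode
from urllib.request import urlopen

ESEARCH = "https://eutils.ncbi.nlm.nih.gov/entrez/eutils/esearch.fcgi"


def esearch_url(term: str, retmax: int = 20) -> str:
    """Hypothetical helper: build a PubMed query URL that returns JSON."""
    params = {"db": "pubmed", "term": term, "retmode": "json", "retmax": retmax}
    return f"{ESEARCH}?{urlencode(params)}"


def parse_hits(payload: str) -> tuple[int, list[str]]:
    """Return the total match count and the PMIDs in this response."""
    result = json.loads(payload)["esearchresult"]
    return int(result["count"]), result["idlist"]


def search(term: str) -> tuple[int, list[str]]:
    """Run the query over the network."""
    with urlopen(esearch_url(term), timeout=30) as response:
        return parse_hits(response.read().decode("utf-8"))


# Hypothetical terms; [tiab] restricts a match to title or abstract
queries = {
    "precedents": "enteroendocrine[tiab] AND single-cell[tiab]",
    "benchmarks": "spatial transcriptomics[tiab] AND benchmark[tiab]",
}
for purpose, term in queries.items():
    print(purpose, esearch_url(term))
```

Match counts are only a starting point; calibrating a risk score still requires reading the papers.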

**Questions to ask the user:**
- What specific searches would help calibrate risk?
- Are there particular papers that informed the assumptions?
- Are there technical benchmarks to look up?

### Phase 8: Revised Project Plan

Based on the risk analysis, Claude should help create a revised plan:

#### Option A: De-Risk the Current Plan
- Reorder experiments to test high-risk assumptions early
- Add complementary approaches
- Design multiple-candidate strategies
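
The payoff from reordering can be estimated. This sketch assumes experiments run one at a time, are independent, can run in any order, and that work stops at the first failure. Under those assumptions, sorting by months divided by probability of failure minimizes the expected time to a verdict. The names and numbers are hypothetical.

```python
import math

Experiment = tuple[str, float, float]  # (name, months, probability it passes)


def expected_months(plan: list[Experiment]) -> float:
    """Expected time spent if work stops at the first failed experiment."""
    total, still_running = 0.0, 1.0
    for _, months, p_pass in plan:
        total += still_running * months
        still_running *= p_pass
    return total


def reorder(plan: list[Experiment]) -> list[Experiment]:
    """Put quick, likely-to-fail experiments first."""
    def months_per_failure(step: Experiment) -> float:
        _, months, p_pass = step
        # an experiment that cannot fail goes last
        return months / (1 - p_pass) if p_pass < 1 else math.inf

    return sorted(plan, key=months_per_failure)


# Hypothetical plan, listed easy-first
plan = [("easy", 6, 0.95), ("uncertain", 6, 0.55), ("scary", 4, 0.25)]
print(f"{expected_months(plan):.1f}")           # 13.8
print(f"{expected_months(reorder(plan)):.1f}")  # 6.3
```

The overall chance of success is the same in both orders; only the time spent before learning the answer changes.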

#### Option B: Reframe the Project
- Adjust scope while maintaining impact
- Change biological system
- Modify technical approach

#### Option C: Pick a Different Project
Sometimes the honest answer is: "This has too many miracles." That's valuable to know BEFORE investing years.

## Output Deliverable

Claude should produce a **2-page Risk Assessment Document**:

### Page 1: Assumption Analysis Table

| Assumption | Type* | Risk† | Time‡ | Notes |
|------------|-------|-------|-------|-------|
| [Assumption 1] | Bio/Tech | 1-5 | X mo | [Rationale for score] |
| [Assumption 2] | Bio/Tech | 1-5 | X mo | [Rationale for score] |
| ... | ... | ... | ... | ... |

*Bio = Biological reality, Tech = Technical capability  
†Risk: 1=very likely to 5=very unlikely  
‡Time to test in months

#### Risk Profile Summary:
- **Total Assumptions:** X
- **High Risk (4-5):** X assumptions
- **Late High Risk (>18mo):** X assumptions
- **Critical Path:** [Identify the chain of dependent assumptions]
- **Overall Assessment:** [Green/Yellow/Red light with explanation]
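
The table and its counts can be generated from the same rows so they never disagree. A minimal sketch with hypothetical names and rows; sorting the riskiest rows to the top is an assumption, and the critical path and overall assessment are left to judgment.

```python
from typing import NamedTuple


class Row(NamedTuple):
    """Hypothetical record matching the table columns."""
    assumption: str
    kind: str  # "Bio" or "Tech"
    risk: int
    months: int
    notes: str


def page_one(rows: list[Row]) -> str:
    lines = [
        "| Assumption | Type | Risk | Time | Notes |",
        "|------------|------|------|------|-------|",
    ]
    # assumption: highest risk first, then latest readout
    for r in sorted(rows, key=lambda r: (-r.risk, -r.months)):
        lines.append(
            f"| {r.assumption} | {r.kind} | {r.risk} | {r.months} mo | {r.notes} |"
        )
    high = [r for r in rows if r.risk >= 4]
    late = [r for r in high if r.months > 18]
    lines += [
        "",
        f"- **Total Assumptions:** {len(rows)}",
        f"- **High Risk (4-5):** {len(high)}",
        f"- **Late High Risk (>18mo):** {len(late)}",
    ]
    return "\n".join(lines)


rows = [
    Row("Assay has enough throughput", "Tech", 2, 3, "Pilot data in hand"),
    Row("Proteins interact", "Bio", 4, 5, "Indirect evidence only"),
    Row("Knockout has a phenotype", "Bio", 5, 24, "No precedent found"),
]
print(page_one(rows))
```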

### Page 2: Risk Mitigation Plan

#### Top 3 High-Risk Assumptions:
For each:
1. **The Assumption:** [Stated clearly]
2. **Current Risk Level & Timeline:** X (risk) at Y months
3. **Why This Risk Exists:** [Explanation]
4. **Mitigation Strategy:** [From Strategies 1-5 above]
5. **Go/No-Go Experiment:**
   - Experiment design
   - Success criteria
   - Timeline
   - What you'll do if it fails

#### Revised Project Timeline:
```
Month 0-6:   [Early go/no-go experiments]
Month 6-12:  [Based on go/no-go results]
Month 12-18: [...]
Month 18+:   [...]
```

#### Contingency Plans:
- **If assumption X fails:** [Plan B]
- **If assumption Y fails:** [Plan C]
- **Multiple success paths:** [How the project can succeed in different ways]

#### Decision Points:
- **Month X:** Evaluate [assumptions A, B] → Go/Pivot/Stop decision
- **Month Y:** Evaluate [assumptions C, D] → Go/Pivot/Stop decision

## Practical Examples

### Example 1: scRNA-seq for Enteroendocrine Cells

**High-Risk Assumptions Identified:**
1. "New cell types can be validated experimentally" (Risk 5, 24 months)
2. "Knockout will yield biologically relevant phenotype" (Risk 5, 30 months)

**Problem:** Two risk-5 assumptions at 24+ months = RED FLAG

**Mitigation Applied:**
- Reframe to study known but poorly characterized cells (reduces Risk 5→3)
- Switch to liver instead of intestine (improves validation timeline: 30→18 months)
- Add spatial transcriptomics (provides earlier validation checkpoint at 16 months)
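
A rough calculation suggests what the reframing buys. This sketch assumes the two assumptions are independent, scores each at the midpoint of its band (Risk 5 = 5%, Risk 3 = 55%), applies the 5→3 reduction to the first assumption only, and treats the switch to liver as changing timing rather than risk.

$$
P_{\text{before}} = 0.05 \times 0.05 = 0.0025, \qquad P_{\text{after}} = 0.55 \times 0.05 = 0.0275
$$

Under these assumptions the odds improve 11-fold but remain low, so the knockout phenotype is still the assumption to test as early as possible.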

### Example 2: Bacterial Therapy for Chronic Kidney Disease

**High-Risk Assumption Identified:**
"Key uremic toxins leading to effects can be determined" (Risk 4, unknown timeline)

**Problem:** Critical assumption with unclear path to resolution

**Mitigation Applied:**
- Focus on known lead toxins, indoxyl sulfate (IS) and p-cresyl sulfate (PCS), rather than discovering new ones
- Add a parallel track: test multiple toxin candidates
- Design the study so that identifying the toxin is itself the outcome (multiple success paths)

## Key Principles to Remember

1. **Try to Convince Yourself You're Wrong:** The goal is critical evaluation, not confirmation of what you hope is true.

2. **Ignore Everything But Key Risk Points:** Don't get distracted by easy tasks. The high-risk assumptions aren't going away.

3. **Early and Often:** Design go/no-go experiments at the earliest feasible moment.

4. **Be Candid About Risk:** When presenting ideas, acknowledging risk makes your case MORE convincing, not less.

5. **No Risk, No Interest:** The goal isn't zero risk—it's understood, quantified, manageable risk.

6. **Risk Can Change:** Technical assumptions may improve as methods advance. Build this into your planning.

7. **Compare Risk Profiles:** Evaluate multiple projects in parallel to compare risk profiles and make better choices.

8. **Watch for the Ostrich Pattern:** Are you avoiding the scary experiment? That's human nature, but it's also a critical failure mode.

## Warning Signs

**Warning signs include:**
- Risk level 5 assumptions >2 years out
- More than 3 assumptions at risk level 4-5
- Highest-risk assumptions at the END of the timeline
- Rationalizing why high-risk assumptions will "probably work out"
- Planning to "start with the easy stuff" while avoiding risk tests
- Inability to articulate clear go/no-go criteria

**Good shape indicators:**
- Highest-risk tests happen in first 6 months
- Multiple paths to success exist
- Clear plans for what to do if key assumptions fail
- Risk is distributed across the timeline
- Experiments test assumptions rather than confirm hopes

## Getting Started

Claude should begin with Phase 1 by asking for:
1. The project summary from Skill 1
2. Project timeline expectations
3. What concerns the user most about this project

Together, Claude and the user will build a rigorous risk assessment that improves the likelihood of success and helps the user avoid spending years on a project with insurmountable obstacles.

---

*Remember: Spending time on risk analysis is the most valuable investment a scientist can make. A well-understood risk profile enables moving forward with confidence or pivoting with clarity—both are valuable outcomes.*
