# SKILL 3: Optimization Function Selection

## Overview
This skill helps scientists articulate HOW their project should be evaluated and define what success means. Skill 2 focused on likelihood of success (the X-axis of problem selection); this skill focuses on impact if successful (the Y-axis), and breaks that impact into two framework-specific axes of its own. The key insight: **value is in the eye of a belief system**, so scientists must state their value creation framework explicitly and lead with it.

## Core Principle

**"Pick the right optimization function."**

Different types of projects should be evaluated by different metrics. A common source of conflict between trainees and PIs, or between authors and referees, is disagreement about which category a project falls under. The root cause is often a failure to articulate the evaluation criteria clearly.

## The Fundamental Truth

The default state of:
1. Every new discovery is **irrelevance**
2. Every new technology is **non-use**
3. Every company is **death**

Scientists must actively work against these defaults by choosing the right metrics and scoring well on at least one axis.

## The Skill Workflow

### Phase 1: Project Categorization (5 minutes)

First, Claude should determine what type of project the user is pursuing:

**Question 1: What is the primary goal?**
- A. Understand how biology works (fundamental knowledge)
- B. Enable new experiments or capabilities (tool/technology)
- C. Solve a practical problem (invention/application)
- D. Something else (please describe)

**Question 2: What would "success" look like in 3-5 years?**
- 1-2 sentences describing the ideal outcome

**Question 3: Who cares if this succeeds?**
- Academic researchers in the subfield?
- Broader scientific community across fields?
- Clinicians or practitioners?
- Industry partners or companies?
- General public or specific communities?
- All of the above?

Based on the answers, Claude should help identify the right optimization function.

### Phase 2: Understanding the Three Main Frameworks

#### Framework 1: Basic Science
**Axes:** How general/fundamental is the object of study? × How much did we learn?

**Philosophy:** A high score on EITHER axis yields substantial impact. You don't need both.
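
The either-axis rule can be made concrete with a minimal sketch, assuming an illustrative numeric scale (Low = 1, Medium = 2, High = 3) that this skill does not prescribe. With x and y as the two axis scores, the rule behaves more like a maximum than like the literal product that the × sign might suggest:

$$
\begin{aligned}
&I_{\max}(x, y) = \max(x, y), \qquad I_{\times}(x, y) = x \, y \qquad \text{(assumed scale: Low}=1,\ \text{Medium}=2,\ \text{High}=3\text{)} \\
&\text{High/Low:} \quad I_{\max}(3, 1) = 3, \quad I_{\times}(3, 1) = 3 \\
&\text{Medium/Medium:} \quad I_{\max}(2, 2) = 2, \quad I_{\times}(2, 2) = 4
\end{aligned}
$$

On this scale the product would rank a project that is middling on both axes above one that excels on a single axis, while the maximum gives the ordering the either-axis rule intends.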

**Examples:**
- **High Generality, Medium Learning:** Ribosome stalling complex
  - Updates understanding of translation (fundamental process)
  - Scores well because translation is universal
  
- **Medium Generality, High Learning:** Oxytricha germ-line nucleus
  - Its extensive genome rearrangements may not be shared by other organisms
  - BUT the elegant mapping of them scores highly on how much we learned
  - May yield tools for genome editing (bonus)
  
- **High on Both Axes (Landmark):** RNA interference, biomolecular condensates
  - These are rare; don't expect every project to land here
  - Aim instead to score well on at least one axis

**Key Questions:**
- How many systems/organisms does this apply to?
- Does it update understanding of a fundamental process?
- Will textbooks need to be rewritten?
- What new questions does this open?

#### Framework 2: Technology Development
**Axes:** How widely will it be used? × How critical is it for the application?

**Philosophy:** Again, a high score on EITHER axis is sufficient.

**Examples:**
- **Widely Used, Not Critical:** BLAST
  - Used in countless projects
  - Rarely THE critical tool, but enormous cumulative impact
  
- **Not Widely Used, Highly Critical:** Cryo-electron tomography
  - Too complicated for broad adoption
  - But generates stunning data that's impossible to get otherwise
  - When you need it, nothing else works
  
- **High on Both Axes (Game-Changing):** 
  - GFP, CRISPR, AlphaFold (the famous ones)
  - But also: lentiviral delivery, cell sorting, massively parallel sequencing
  - Technologies we cannot imagine living without

**Key Questions:**
- How many labs would adopt this?
- For what fraction of experiments is this THE enabling technology?
- What becomes possible that wasn't before?
- How hard is it to implement?

**Critical Rule:** A tool that won't be widely used AND isn't critical for an application probably isn't worth building.

#### Framework 3: Typical Invention/Application
**Axes:** How much good? × For how many people?

**Philosophy:** Useful for translational work, frugal science, and global health.

**Examples:**
- Foldscope: Paper microscope accessible to millions of students globally
- Neglected tropical disease intervention: Quality-adjusted life years per $100
- Medical device: Number of patients who can access treatment

**Key Questions:**
- What problem does this solve?
- How many people have this problem?
- How much better is their life if you solve it?
- What's the cost per person helped?
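
When benefit and reach are both countable, these questions reduce to simple arithmetic. A minimal sketch, assuming b is the benefit per person helped, N the number of people with the problem, r the fraction of them actually reached, and C the total cost; the symbols and all numbers are hypothetical:

$$
\begin{aligned}
&G = b \, r \, N, \qquad c = \frac{C}{r \, N} \\
&\text{hypothetical inputs:} \quad b = 0.2 \text{ QALY}, \quad N = 100{,}000, \quad r = 0.5, \quad C = 1{,}000{,}000 \text{ USD} \\
&G = 0.2 \times 0.5 \times 100{,}000 = 10{,}000 \text{ QALYs} \\
&c = \frac{1{,}000{,}000}{0.5 \times 100{,}000} = 20 \text{ USD per person helped}
\end{aligned}
$$

Here G is the total good and c the cost per person helped. Keeping r separate guards against counting everyone who has the problem as someone the invention will reach.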

### Phase 3: Selecting and Articulating Your Framework

Based on your Phase 1 responses, let me help you choose:

**If you selected A (fundamental knowledge):** → Basic Science Framework
**If you selected B (enable experiments):** → Technology Development Framework  
**If you selected C (solve practical problem):** → Invention Framework
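
This routing can be sketched as a lookup from the Phase 1 answer to a framework and its two axes. It is a minimal sketch: the names `Framework` and `select_framework` are hypothetical, and the X/Y assignment follows the Practical Examples section.

```python
from typing import NamedTuple


class Framework(NamedTuple):
    """Hypothetical record for a framework and its two axes."""
    name: str
    x_axis: str
    y_axis: str


FRAMEWORKS = {
    "A": Framework("basic science",
                   "How general is the object of study?",
                   "How much did we learn?"),
    "B": Framework("technology development",
                   "How widely will it be used?",
                   "How critical is it for the application?"),
    "C": Framework("invention",
                   "How much good?",
                   "For how many people?"),
}


def select_framework(answer: str) -> Framework:
    """Map a Phase 1 answer (A/B/C, any case) to its framework."""
    key = answer.strip().upper()
    if key not in FRAMEWORKS:
        raise ValueError(f"expected A, B, or C, got {answer!r}")
    return FRAMEWORKS[key]


print(select_framework("b").name)  # technology development
```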

**Claude should then ask the user to make the choice explicit:**

1. **State Your Framework:** "This project should be evaluated as [basic science/technology development/invention]."

2. **Define Your Axes:** 
   - X-axis measures: [specific metric]
   - Y-axis measures: [specific metric]

3. **Make Your Case:**
   - X-axis score (Low/Medium/High): [Your assessment + reasoning]
   - Y-axis score (Low/Medium/High): [Your assessment + reasoning]

4. **Threshold Check:** 
   - Do you score at least MEDIUM-HIGH on one axis?
   - If both axes score LOW-MEDIUM or below, the project lacks a convincing case for impact
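
The threshold check can be sketched as a comparison on the stronger axis. This is a minimal sketch, assuming a six-level ordinal scale built from the labels used in this skill and reading MEDIUM-HIGH as a single level between MEDIUM and HIGH. The names `Score` and `threshold_check` and the "borderline" outcome for a best score of MEDIUM are hypothetical.

```python
from enum import IntEnum


class Score(IntEnum):
    """Assumed ordinal scale; only the ordering matters, not the values."""
    LOW = 1
    LOW_MEDIUM = 2
    MEDIUM = 3
    MEDIUM_HIGH = 4
    HIGH = 5
    VERY_HIGH = 6


def threshold_check(x: Score, y: Score) -> str:
    """Judge a project by its stronger axis, since either axis suffices."""
    best = max(x, y)
    if best >= Score.MEDIUM_HIGH:
        return "pass"
    if best <= Score.LOW_MEDIUM:
        return "problem"
    # Assumption: a best score of exactly MEDIUM calls for further discussion.
    return "borderline"


# BLAST as scored in the Practical Examples: very widely used, rarely essential.
print(threshold_check(Score.VERY_HIGH, Score.LOW_MEDIUM))  # pass
```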

### Phase 4: Alternative or Custom Metrics

Sometimes the standard frameworks don't fit and a custom metric captures the project's value better.

**Alternative Metric Examples:**
- **Frugal Science:** How many children in low/middle-income countries gain access to microscopy?
- **Neglected Disease:** Quality-adjusted life years saved per $100 invested
- **Sustainability:** Tons of CO₂ equivalent prevented × cost-effectiveness
- **Equity:** Reduction in disparity metric × number of people affected
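
Writing a custom metric as a formula forces its units into the open. Below is a minimal sketch of two of these metrics, assuming the disparity is measured as a gap in percentage points; the function names and all input numbers are hypothetical.

```python
def qalys_per_100_usd(qalys_gained: float, cost_usd: float) -> float:
    """Neglected disease metric: QALYs saved per 100 USD invested."""
    if cost_usd <= 0:
        raise ValueError("cost must be positive")
    return 100 * qalys_gained / cost_usd


def equity_index(gap_before: float, gap_after: float, people: int) -> float:
    """Equity metric: reduction in disparity times people affected.

    Assumption: gaps are in percentage points, so the result is in
    percentage-point-people. A widening gap gives a negative index.
    """
    return (gap_before - gap_after) * people


# Hypothetical inputs, for illustration only.
print(qalys_per_100_usd(500, 250_000))  # 0.2
print(equity_index(30, 20, 5_000))      # 50000
```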

**When to propose alternative metrics:**
- Your work addresses a specific underserved need
- Standard metrics miss your core value proposition
- You're working in an emerging area without established norms
- Your work crosses traditional boundaries

**How to propose alternative metrics:**
1. Explain why standard metrics are insufficient
2. Define your proposed metric clearly
3. Provide a value creation index (two axes)
4. Show how your project scores on these axes

### Phase 5: Comparative Assessment

Even if absolute impact is hard to estimate, comparative assessment is valuable:

**Exercise: Compare 3 Related Projects**

Fill in the table for your project and two alternatives (from the literature or hypothetical):

| Project | Framework | X-Axis Score | Y-Axis Score | Overall |
|---------|-----------|--------------|--------------|---------|
| Yours | [Type] | [L/M/H] + reasoning | [L/M/H] + reasoning | [Assessment] |
| Alt 1 | [Type] | [L/M/H] + reasoning | [L/M/H] + reasoning | [Assessment] |
| Alt 2 | [Type] | [L/M/H] + reasoning | [L/M/H] + reasoning | [Assessment] |

**Comparative Questions:**
- Which would be most impactful if they all work?
- Which has the best risk-adjusted impact?
- Are you pursuing the best option?
- If not, why? (Sometimes there are good reasons: resources, expertise, timing)
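
The first two comparative questions can have different answers, as this minimal sketch shows. It assumes L/M/H map to 1/2/3, that impact is the stronger axis score, and that risk-adjusted impact is that score times a probability of success (for example, an estimate from Skill 2). The `Project` class and all scores and probabilities are hypothetical.

```python
from dataclasses import dataclass

LEVEL = {"L": 1, "M": 2, "H": 3}  # assumed numeric mapping


@dataclass(frozen=True)
class Project:
    name: str
    x: str
    y: str
    p_success: float

    def impact_key(self) -> tuple:
        """Rank by the stronger axis; break ties with the weaker axis."""
        scores = (LEVEL[self.x], LEVEL[self.y])
        return (max(scores), min(scores))

    def risk_adjusted(self) -> float:
        """Assumed definition: probability of success times stronger axis."""
        return self.p_success * self.impact_key()[0]


# Hypothetical rows of the comparison table.
projects = [
    Project("Yours", "H", "L", 0.4),
    Project("Alt 1", "M", "M", 0.8),
    Project("Alt 2", "H", "H", 0.2),
]

best_if_all_work = max(projects, key=Project.impact_key)
best_risk_adjusted = max(projects, key=Project.risk_adjusted)
print(best_if_all_work.name)    # Alt 2
print(best_risk_adjusted.name)  # Alt 1
```

Because the numbers are ordinal guesses, and projects under different frameworks use different axes, the ranking is best treated as a prompt for discussion rather than a verdict.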

### Phase 6: Avoiding Metric Mismatch

**Common Mismatches:**

#### Mismatch 1: Basic Science Evaluated as Technology
**Scenario:** You're doing fundamental biology, but reviewers ask "How widely will this be used?"

**Problem:** They're evaluating basic science with technology metrics

**Solution:** Explicitly frame as basic science. Lead with: "This updates our understanding of [fundamental process], which is conserved across [many systems]."

#### Mismatch 2: Technology Evaluated as Basic Science
**Scenario:** You're building a tool, but reviewers ask "How much did we learn about biology?"

**Problem:** They're evaluating technology with basic science metrics

**Solution:** Explicitly frame as technology development. Lead with: "This enables experiments that are currently impossible, which [X] labs need for [Y] applications."

#### Mismatch 3: Within-Category Confusion
**Scenario:** Your basic science is specific but deep, but reviewers want broad generality

**Problem:** They assume a high score is required on both axes, when either one suffices

**Solution:** Explicitly acknowledge: "While this may not be universal, the depth of mechanistic insight scores highly on the learning axis."

#### Mismatch 4: Time Horizon Mismatch
**Scenario:** You're working on long-term fundamental research, but reviewers want immediate impact

**Problem:** Different value systems about when impact should materialize

**Solution:** Articulate your time horizon explicitly and provide historical examples of similar timelines
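
Mismatches 1 to 3 share one test: which axis is the reviewer asking about, and does it belong to the project's framework? A minimal sketch follows, assuming the reviewer's question has already been mapped by hand to a short axis label. The labels and the `diagnose` function are hypothetical, and the time horizon mismatch is not covered because it does not concern an axis.

```python
# Hypothetical short labels for each framework's two axes.
AXES = {
    "basic science": {"generality", "learning"},
    "technology": {"breadth of use", "criticality"},
    "invention": {"good per person", "people reached"},
}


def diagnose(framework: str, strong_axis: str, reviewer_axis: str) -> str:
    """Classify a reviewer's question relative to the project's framework."""
    if reviewer_axis not in AXES[framework]:
        # Find the framework the reviewer's axis comes from, if any.
        source = next(
            (name for name, axes in AXES.items() if reviewer_axis in axes),
            "unlisted",
        )
        return f"cross-framework: reviewer uses {source} metrics"
    if reviewer_axis != strong_axis:
        return "possible within-category confusion"
    return "aligned"


print(diagnose("basic science", "learning", "breadth of use"))
# cross-framework: reviewer uses technology metrics
```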

### Phase 7: Value System Discussion

In this phase, Claude explicitly discusses what the user believes matters:

**Questions for Reflection:**

1. **What drives the user?**
   - Discovery and understanding?
   - Enabling others?
   - Solving problems?
   - Building things?

2. **What would make the user proud?**
   - Paper in Cell/Nature/Science?
   - Tool used by hundreds of labs?
   - Treatment reaching patients?
   - Opening a new field?

3. **How does the user want to be remembered?**
   - "Discovered X"
   - "Built Y that enabled Z"
   - "Solved problem W"
   - "Trained students who went on to..."

4. **Whose approval matters?**
   - Specific senior scientists in the field?
   - Broader community across fields?
   - Practitioners who use tools?
   - People whose lives are improved?

**There are no wrong answers, but alignment matters:**
- The project should match the user's value system
- The evaluation framework should match the project type
- Communication should lead with the framework

### Phase 8: Literature Benchmarking

Claude should use PubMed to benchmark impact in the user's area:

**Searches should include:**

1. **Impact Exemplars:** Papers the user considers high-impact in the field
   - What framework did they use (implicitly or explicitly)?
   - How did they score on the axes?
   - What made them successful?

2. **Analogous Projects:** Similar approaches or systems
   - How were they evaluated?
   - What impact did they achieve?
   - What can be learned from their framing?

3. **Field Expectations:** What's typical for the area?
   - Are basic science papers common?
   - Is technology development valued?
   - What level of impact is "good enough"?

**Questions to ask the user:**
- What papers should be analyzed as benchmarks?
- What search terms capture the field's impact exemplars?
- Are there specific journals or authors whose framing is worth emulating?
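
The user's search terms and journals can be turned into a PubMed query programmatically. This is a minimal sketch, assuming access through the NCBI E-utilities ESearch endpoint (this skill does not specify how PubMed is reached). The helper names and the example terms are hypothetical, and only `search` touches the network.

```python
import json
from urllib.parse import urlencode
from urllib.request import urlopen

# Assumption: PubMed is queried through NCBI E-utilities ESearch.
ESEARCH = "https://eutils.ncbi.nlm.nih.gov/entrez/eutils/esearch.fcgi"


def build_search_url(terms, journals=(), retmax=20):
    """Require every term in title/abstract; optionally limit to journals."""
    query = " AND ".join(f'"{term}"[tiab]' for term in terms)
    if journals:
        journal_filter = " OR ".join(f'"{name}"[ta]' for name in journals)
        query += f" AND ({journal_filter})"
    params = {
        "db": "pubmed",
        "term": query,
        "retmode": "json",
        "retmax": retmax,
        "sort": "relevance",
    }
    return f"{ESEARCH}?{urlencode(params)}"


def parse_pmids(payload):
    """Extract the PubMed ID list from an ESearch JSON response."""
    return json.loads(payload)["esearchresult"]["idlist"]


def search(terms, journals=(), retmax=20):
    """Run the query and return matching PubMed IDs (needs network access)."""
    with urlopen(build_search_url(terms, journals, retmax), timeout=30) as resp:
        return parse_pmids(resp.read().decode("utf-8"))


# Hypothetical query; printing the URL makes no request.
url = build_search_url(["ribosome stalling"], journals=["Cell", "Nature"])
print(url)
```

Relevance sorting reflects how well a record matches the query, not its impact, so the user still needs to judge which hits count as exemplars.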

### Phase 9: Communication Strategy

Once the framework is selected, here's how to lead with it:

#### In Talks:
**Opening Frame (within first 2 slides):**
- "The goal of this work is to understand [fundamental process X] in [general system Y]" → Basic science
- "We're developing a technology that will enable [critical experiment X] for [community Y]" → Technology
- "This invention addresses [problem X] affecting [N] people" → Application

#### In Papers:
**Abstract Structure:**
- State your framework implicitly through word choice
- Basic science: "reveals," "demonstrates," "shows that"
- Technology: "enables," "provides," "makes it possible to"
- Application: "solves," "addresses," "improves"
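
A rough way to see which framework a draft abstract signals is to count these phrases. This is a minimal sketch using only the phrases listed above; the function name and the draft text are hypothetical, and exact matching will miss inflected forms such as "enabled".

```python
import re

SIGNALS = {
    "basic science": ["reveals", "demonstrates", "shows that"],
    "technology": ["enables", "provides", "makes it possible to"],
    "application": ["solves", "addresses", "improves"],
}


def framework_signals(abstract: str) -> dict:
    """Count whole-phrase, case-insensitive matches for each framework."""
    # Collapse line breaks so multi-word phrases still match.
    text = " ".join(abstract.lower().split())
    return {
        framework: sum(
            len(re.findall(rf"\b{re.escape(phrase)}\b", text))
            for phrase in phrases
        )
        for framework, phrases in SIGNALS.items()
    }


# Hypothetical draft text.
draft = (
    "This method enables live imaging and makes it possible to track "
    "single ribosomes. It also reveals a pause site."
)
print(framework_signals(draft))
# {'basic science': 1, 'technology': 2, 'application': 0}
```

If the highest count belongs to a framework other than the one chosen in Phase 3, the wording may be inviting a metric mismatch.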

#### In Grants:
**Broader Impact Section:**
- Explicitly name your evaluation framework
- Provide the two-axis assessment
- Score yourself on each axis with evidence

#### With Your PI/Committee:
**Alignment Conversation:**
- "I want to make sure we're aligned on how this should be evaluated"
- "I see this as [framework], scoring [X] on [axis 1] and [Y] on [axis 2]"
- "Do you agree, or do you see it differently?"
- "This matters because..." [explain downstream implications]

## Output Deliverable

Claude should produce a **2-page Impact Assessment Document**:

### Page 1: Framework and Scoring

#### Project Categorization:
- **Type:** Basic Science / Technology Development / Invention / Custom
- **Rationale:** [Why this categorization fits]

#### Optimization Function:
- **X-Axis:** [Metric name and definition]
- **Y-Axis:** [Metric name and definition]
- **Custom Rationale (if applicable):** [Why standard metrics don't fit]

#### Self-Assessment:

**X-Axis Score: [Low/Medium/High]**
- Evidence: [Specific reasons for this score]
- Examples: [Comparable projects or benchmarks]
- PubMed Support: [Key papers that inform assessment]

**Y-Axis Score: [Low/Medium/High]**
- Evidence: [Specific reasons for this score]
- Examples: [Comparable projects or benchmarks]
- PubMed Support: [Key papers that inform assessment]

**Overall Assessment:**
- Score on at least one axis: ☑ Yes / ☐ No
- Strong justification: ☑ Yes / ☐ No
- Aligned with your values: ☑ Yes / ☐ No

#### Visual Framework:
```
         [Your Project Type]
              
Y-Axis    |           ★ Your Project
[Metric]  |         /
          |       /
          |     /
          |   /
          |_________________
              X-Axis [Metric]
              
★ = Your project
Reference projects plotted for context
```
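
A text plot with reference projects can be generated from the axis scores. This is a minimal sketch, assuming a six-level scale built from the labels used in this skill. The BLAST and cryo-electron tomography scores come from the Practical Examples section; the `plot` function and the position of the user's project (`*`) are hypothetical.

```python
# Assumed ordinal scale, lowest to highest.
LEVELS = ["LOW", "LOW-MEDIUM", "MEDIUM", "MEDIUM-HIGH", "HIGH", "VERY HIGH"]


def plot(points: dict) -> str:
    """Draw one-character markers on a grid; later points overwrite earlier ones."""
    n = len(LEVELS)
    grid = [["."] * n for _ in range(n)]
    for marker, (x, y) in points.items():
        # Row 0 is the top of the plot, so the Y index is flipped.
        grid[n - 1 - LEVELS.index(y)][LEVELS.index(x)] = marker
    rows = [
        f"{label:>11} | " + " ".join(row)
        for label, row in zip(reversed(LEVELS), grid)
    ]
    rows.append(" " * 12 + "+" + "-" * (2 * n))
    return "\n".join(rows)


chart = plot({
    "B": ("VERY HIGH", "LOW-MEDIUM"),  # BLAST
    "C": ("LOW", "VERY HIGH"),         # cryo-electron tomography
    "*": ("MEDIUM", "HIGH"),           # hypothetical user project
})
print(chart)
```

Reference projects should share the user's framework so that the axes mean the same thing for every point.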

### Page 2: Communication and Alignment

#### Value System Alignment:
- **What Drives You:** [Discovery/Enabling/Problem-solving/Building]
- **Success Definition:** [What would make this worthwhile]
- **Approval Sources:** [Whose opinion matters and why]
- **Framework Fit:** [How project aligns with values]

#### Potential Mismatches to Avoid:
1. [Specific mismatch type]
   - Scenario: [When this might happen]
   - Prevention: [How to frame to avoid it]

2. [Another mismatch]
   - Scenario: [When this might happen]
   - Prevention: [How to frame to avoid it]

#### Communication Strategy:

**For Talks:**
- Opening frame: [Exact language to use in first 2 slides]
- Key phrases: [Vocabulary that signals your framework]

**For Papers:**
- Abstract structure: [Framework-appropriate language]
- Impact statement: [How to articulate in discussion]

**For Grants:**
- Broader impact: [How to score yourself explicitly]
- Justification: [Evidence for scores]

**For Mentors:**
- Alignment question: [Exact question to ask]
- Your perspective: [How you see it]
- Discussion points: [What matters for alignment]

#### Comparative Analysis:

| Project | Type | X-Score | Y-Score | Notes |
|---------|------|---------|---------|-------|
| Yours | [Type] | [L/M/H] | [L/M/H] | [Key strengths] |
| Benchmark 1 | [Type] | [L/M/H] | [L/M/H] | [What you can learn] |
| Benchmark 2 | [Type] | [L/M/H] | [L/M/H] | [What you can learn] |
| Alternative | [Type] | [L/M/H] | [L/M/H] | [Why not pursuing] |

#### Action Items:
1. [Specific step to strengthen X-axis score or argument]
2. [Specific step to strengthen Y-axis score or argument]
3. [Communication alignment with key stakeholders]

## Practical Examples

### Example 1: Ribosome Stalling (Basic Science)
- **Framework:** Basic science
- **X-Axis (Generality):** HIGH (translation is universal)
- **Y-Axis (Learning):** MEDIUM (mechanism of one quality control system)
- **Assessment:** High on generality alone = substantial impact
- **Communication:** "Updates our understanding of translation quality control"

### Example 2: BLAST (Technology)
- **Framework:** Technology development
- **X-Axis (Widely Used):** VERY HIGH—used by virtually all molecular biologists
- **Y-Axis (Critical):** LOW-MEDIUM—helpful but rarely essential
- **Assessment:** Extreme breadth of use = enormous cumulative impact
- **Communication:** "Enables rapid sequence comparison across all biological databases"

### Example 3: Cryo-Electron Tomography (Technology)
- **Framework:** Technology development
- **X-Axis (Widely Used):** LOW (complex, expensive, specialized)
- **Y-Axis (Critical):** VERY HIGH (generates data that cannot be obtained any other way)
- **Assessment:** Extreme criticality within a niche = high impact
- **Communication:** "Enables 3D visualization of molecular machines in native cellular context"

### Example 4: Foldscope (Invention)
- **Framework:** Invention (custom metric)
- **X-Axis (Good):** MEDIUM—functional microscopy
- **Y-Axis (People):** VERY HIGH—millions of students globally
- **Assessment:** Massive reach × modest utility = transformative for education
- **Communication:** "Democratizes microscopy for global education"

## Key Principles to Remember

1. **Value Is in the Eye of a Belief System:** Make yours explicit.

2. **Lead with Your Metric:** Don't assume others share your framework.

3. **Either Axis Suffices:** You don't need both; just score well on one.

4. **Articulate Early:** Discuss with mentors before you're 2 years in.

5. **Avoid the Default State:** Work actively against irrelevance and non-use.

6. **Compare Rather Than Estimate Absolutes:** Even a rough comparison beats ignoring impact.

7. **Align Communication:** Your words should signal your framework.

8. **Match Project to Values:** Life is too short for misaligned work.

## Warning Signs

**Warning signs include:**
- Inability to articulate which framework applies
- Scoring LOW on both axes
- A mismatch between project type and evaluation framework
- Differing frameworks between user and PI that have never been discussed
- Using basic science metrics for a tool, or technology metrics for basic science
- Never explicitly discussing impact assessment

**Signs the project is in good shape:**
- Clear statement of the optimization function
- At least a MEDIUM-HIGH score on one axis
- A framework that matches the project type
- Alignment with key stakeholders
- Communication that clearly signals the framework
- Benchmarking against comparable work

## Getting Started

Claude should begin Phase 1 by asking:
1. What is the primary goal? (A/B/C/D)
2. What would success look like in 3-5 years?
3. Who cares if this succeeds?

Together, Claude and the user will select the right optimization function and position the work for maximum impact.

---

*Remember: Impact assessment isn't about ego. It's about ensuring the work matters in the way the scientist wants it to matter. Explicit framing prevents years of misalignment.*
