# SKILL 4: Parameter Fixation Strategy

## Overview
This skill helps scientists strategically decide which parameters to fix and which to keep flexible in their project. The paradox: too many fixed parameters create brittleness, but too few cause paralysis. The key is to fix ONE parameter thoughtfully and let the others float, because constraints engender creativity.

## Core Principle

**"Fix one parameter; let the others float."**

Most failure modes in ideation involve fixing too many parameters at the outset (system + method + application). Conversely, statements like "I want to do impactful work in cell engineering" are so broad they cause paralysis. The sweet spot: fix one meaningful constraint and let creativity flow within that boundary.

## What Are Project Parameters?

Parameters are the choices that define your project:

**Common Parameters:**
- **System:** Which organism/cell type/tissue/molecule?
- **Question:** What biological phenomenon to study?
- **Tool/Method:** Which experimental approach?
- **Application:** What practical use or goal?
- **Output:** What form will results take?
- **Collaborators:** Who will you work with?
- **Timeline:** How fast must you move?
- **Resources:** What's available/necessary?

## The Skill Workflow

### Phase 1: Parameter Inventory (10 minutes)

First, let's identify what's already fixed in your current project idea:

**Question 1: List your project parameters**

For each category, mark it as **FIXED** (F: must stay) or **FLOATING** (FL: could change):

| Parameter Type | Your Choice | Status (F/FL) | Why Fixed? |
|----------------|-------------|---------------|------------|
| **System** | [organism/cell/tissue] | F / FL | [reason] |
| **Question** | [biological phenomenon] | F / FL | [reason] |
| **Tool/Method** | [techniques] | F / FL | [reason] |
| **Application** | [use case/goal] | F / FL | [reason] |
| **Timeline** | [duration] | F / FL | [reason] |
| **Resources** | [equipment/funding] | F / FL | [reason] |

**Question 2: Count your fixed parameters**
- How many did you mark as FIXED? _____
- If >2, you may have over-constrained the problem
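
If you prefer to keep the inventory in a file you can revisit, the table and the count can be sketched in a few lines of Python. The `Parameter` record, the function names, and the sample choices are all hypothetical; only the "more than two fixed" threshold comes from this worksheet.

```python
from dataclasses import dataclass


@dataclass(frozen=True)
class Parameter:
    """One row of the inventory table (hypothetical structure)."""
    kind: str            # e.g. "System", "Question"
    choice: str          # your current choice
    fixed: bool          # True = F, False = FL
    why_fixed: str = ""  # only meaningful when fixed is True


def fixed_parameters(inventory: list[Parameter]) -> list[str]:
    """Return the names of the parameters marked FIXED."""
    return [p.kind for p in inventory if p.fixed]


def may_be_over_constrained(inventory: list[Parameter], limit: int = 2) -> bool:
    """Flag the project when more than `limit` parameters are fixed."""
    return len(fixed_parameters(inventory)) > limit


# Hypothetical placeholder entries; replace them with your own.
inventory = [
    Parameter("System", "organism Z", True, "lab resources"),
    Parameter("Question", "open", False),
    Parameter("Tool/Method", "technique X", True, "started this way"),
    Parameter("Application", "goal Y", True, "advisor requirement"),
    Parameter("Timeline", "open", False),
    Parameter("Resources", "open", False),
]

print(fixed_parameters(inventory))         # ['System', 'Tool/Method', 'Application']
print(may_be_over_constrained(inventory))  # True
```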

**Question 3: Why are they fixed?**
For each fixed parameter, which reason applies?
- A. Your expertise/passion
- B. Lab resources/capabilities
- C. Advisor requirements
- D. Your belief that it's the "best" solution
- E. Historical accident (you started this way)

### Phase 2: The GLP-1 Example (Case Study)

Let's learn from a concrete example:

**Proposed Project:** Engineer a T cell to produce GLP-1 (glucagon-like peptide-1) for continuous supply.

**Analysis: What's Fixed?**
1. Improving GLP-1 receptor agonist delivery characteristics (the problem)
2. Using an engineered T cell (the solution)

**Problem:** Fixing both the problem and the solution at once forces a poor technique-application match

**Alternative Framings:**

**If you fix Parameter 1 (GLP-1 delivery):**
- Let the solution float
- Better options: peptide engineering for extended half-life, oral peptides, small molecules, B cells (better protein secretion)
- Why T cell is suboptimal: Not designed for protein secretion
- **Best for:** Trainee in metabolism lab who cares about GLP-1

**If you fix Parameter 2 (Engineered T cell):**
- Let the application float
- Better options: local-acting peptides (cytokines, chemokines, growth factors) for oncology/autoimmunity/regeneration
- Why GLP-1 is suboptimal: It doesn't leverage the T cell's natural capabilities
- **Best for:** A trainee in an immunology/cell engineering lab

**Key Insight:** Which parameter you fix depends on YOUR interests and your lab's expertise. Both can lead to great projects, but they're DIFFERENT projects.

### Phase 3: Diagnostic Questions

**The Goldilocks Test:**

**Too Many Fixed Parameters (>2):**
- Are you forcing a technique-application match?
- If one assumption fails, does everything fail?
- Are you more attached to HOW than WHAT?
- Does your project sound like: "Use X to do Y in Z"?

**Too Few Fixed Parameters (0, or 1 that is very broad):**
- Do you feel paralyzed about where to start?
- Is your statement overly generic? ("Do impactful work in...")
- Are you avoiding commitment?
- Do you have decision fatigue?

**Just Right (1-2 well-chosen):**
- Do you have creative constraints?
- Can you articulate why THIS constraint matters?
- If one approach fails, do alternatives exist?
- Does the constraint energize you?
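
The count-based part of the test can be sketched as a small decision rule. The function and flag names are hypothetical, and treating two forced-together parameters as "too many" is an assumption drawn from the GLP-1 case, where only two parameters were fixed but the match was still poor.

```python
def goldilocks(n_fixed: int, very_broad: bool = False,
               forced_match: bool = False) -> str:
    """Hypothetical helper: give a rough verdict on a project's constraints."""
    if n_fixed < 0:
        raise ValueError("n_fixed must be non-negative")
    # More than two fixed parameters is over-constrained.
    if n_fixed > 2:
        return "too many"
    # Assumption: two parameters forced together also count as over-constrained.
    if n_fixed == 2 and forced_match:
        return "too many"
    # Nothing fixed, or a single constraint too broad to guide a next step.
    if n_fixed == 0 or (n_fixed == 1 and very_broad):
        return "too few"
    return "just right"


print(goldilocks(2, forced_match=True))  # too many   (GLP-1 + T cell)
print(goldilocks(1))                     # just right (one specific constraint)
print(goldilocks(0))                     # too few    ("impactful work in...")
```

The two flags carry the judgment calls; the count alone can't tell a well-chosen pair from a forced one.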

### Phase 4: The Illumina Example (Constraints Drive Innovation)

**Historical Context:** Next-generation sequencing wasn't designed to an ideal specification; the field worked with what it got, which was Illumina's approach (many short reads).

**Initial Constraint:** Short reads seemed like a limitation
- Not what we would have "asked for"
- Seemed inferior to long reads

**Innovation Unleashed:**
- Computational methods (assembly algorithms)
- Novel applications (RNA-seq, ChIP-seq, ATAC-seq)
- Unexpected uses (protein folding via sequencing)
- Biochemical creativity to work within constraints

**Lesson:** Constraints don't limit creativity; they focus it. If you feel stuck, fix ONE parameter and watch resourcefulness emerge.

### Phase 5: Which Parameter Should You Fix?

**Strategic Questions to Identify the Right Fixed Parameter:**

1. **What can you prototype quickly?**
   - What test article could you build rapidly?
   - Which experimental conditions enable early go/no-go?
   - What gives you the fastest feedback?

2. **What are people around you unusually good at?**
   - Lab expertise?
   - Core facility capabilities?
   - Collaborator strengths?
   - Your unique skill combination?

3. **What do you enjoy so much you don't think of it as work?**
   - System you're passionate about?
   - Technique you love?
   - Type of question that excites you?

4. **What's your competitive advantage?**
   - Unique resource access?
   - Rare skill combination?
   - Proprietary data/reagents?
   - First-mover opportunity?

**Common Strategic Choices:**

**Fix the System (Let question & tool float):**
- Good if: You're an expert in the organism/tissue/cell type
- Enables: Asking multiple questions, trying various tools
- Example: "I study *Drosophila* neural development; I'll let the specific questions and methods emerge"

**Fix the Question (Let system & tool float):**
- Good if: You care deeply about a biological phenomenon
- Enables: Testing across systems, using the best tool for each
- Example: "I want to understand phase separation; I'll study it wherever it's clearest"

**Fix the Tool (Let system & question float):**
- Good if: You're developing or mastering a technology
- Enables: Finding the best applications, comparing across systems
- Example: "I'm building a new microscopy method; I'll find the most impactful uses"

**Fix the Application (Let system & tool float):**
- Good if: You have a specific translational goal
- Enables: Trying multiple approaches, testing in different models
- Example: "I want to treat disease X; I'm open to any validated approach"

### Phase 6: Parameter Flexibility Matrix

For your project, let's create a flexibility assessment:

| Parameter | Currently | Should Be? | If Problem Arises, Could This Float? |
|-----------|-----------|------------|--------------------------------------|
| System | [F/FL] | [F/FL] | Yes / No / Maybe |
| Question | [F/FL] | [F/FL] | Yes / No / Maybe |
| Tool | [F/FL] | [F/FL] | Yes / No / Maybe |
| Application | [F/FL] | [F/FL] | Yes / No / Maybe |
| Timeline | [F/FL] | [F/FL] | Yes / No / Maybe |
| Resources | [F/FL] | [F/FL] | Yes / No / Maybe |

**Analysis:**
- **Flexibility Score:** How many "Yes" or "Maybe" answers are in the last column? _____
- **Risk Assessment:** If fewer than 3 parameters can float, your project is brittle
- **Pivot Potential:** Which parameters provide escape routes?
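
The analysis above reduces to a short tally over the last column of the matrix. In this sketch the function name and sample answers are hypothetical, and counting every "Yes" or "Maybe" as a possible escape route is an assumption.

```python
def flexibility_report(could_float: dict[str, str], min_floating: int = 3) -> dict:
    """Hypothetical helper: summarize the "Could This Float?" column."""
    answers = {name: value.strip().lower() for name, value in could_float.items()}
    invalid = [name for name, value in answers.items()
               if value not in {"yes", "no", "maybe"}]
    if invalid:
        raise ValueError(f"expected Yes/No/Maybe for: {invalid}")
    # Assumption: both "Yes" and "Maybe" count as escape routes.
    pivots = [name for name, value in answers.items() if value != "no"]
    return {
        "score": len(pivots),                   # Flexibility Score
        "brittle": len(pivots) < min_floating,  # Risk Assessment
        "pivots": pivots,                       # Pivot Potential
    }


# Hypothetical answers; replace them with your own.
report = flexibility_report({
    "System": "No", "Question": "Yes", "Tool": "Maybe",
    "Application": "No", "Timeline": "No", "Resources": "No",
})
print(report)  # {'score': 2, 'brittle': True, 'pivots': ['Question', 'Tool']}
```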

### Phase 7: Scenario Planning

For each fixed parameter, let's plan what happens if it becomes untenable:

**Fixed Parameter 1: [Name it]**
- **Why it's fixed:** [Your reason]
- **Risk if this fails:** [What breaks]
- **Contingency:** [What could you float instead]
- **Alternative project:** [If you fixed something else]

**Fixed Parameter 2: [Name it]**
- **Why it's fixed:** [Your reason]
- **Risk if this fails:** [What breaks]
- **Contingency:** [What could you float instead]
- **Alternative project:** [If you fixed something else]

### Phase 8: The Unfixing Exercise

Sometimes you need to unfix parameters to escape a rut:

**Current State:** [Describe your over-constrained project]

**Unfixing Experiment:**

**Try 1: Unfix the System**
- Keep question & tool
- What other systems could you study?
- Which would be easier/faster/more informative?

**Try 2: Unfix the Tool**
- Keep system & question
- What other methods exist?
- Which are more mature/accessible/powerful?

**Try 3: Unfix the Question**
- Keep system & tool
- What other questions could you ask?
- Which would be more impactful/feasible?

**Evaluation:** Does any "unfixed" version seem better than your original? If yes, you over-constrained the project.
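
Each try changes exactly one parameter and holds the other two constant, so the variants can be listed mechanically. A minimal sketch, with a hypothetical function name and placeholder values:

```python
def unfix_one(project: dict[str, str],
              alternatives: dict[str, list[str]]) -> list[dict[str, str]]:
    """Hypothetical helper: list variants that differ from `project` in one parameter."""
    variants = []
    for param, options in alternatives.items():
        for option in options:
            # Skip the current choice; it would just reproduce the original.
            if option != project[param]:
                variants.append({**project, param: option})
    return variants


# Hypothetical placeholders for an over-constrained project.
project = {"system": "S1", "tool": "T1", "question": "Q1"}
alternatives = {
    "system": ["S1", "S2"],    # Try 1
    "tool": ["T2", "T3"],      # Try 2
    "question": ["Q2"],        # Try 3
}

for variant in unfix_one(project, alternatives):
    print(variant)
```

Comparing each variant against the original is still your call; the list only makes sure no single-parameter swap gets overlooked.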

### Phase 9: Literature Reality Check

Let's use PubMed to see how others handled parameter fixation:

**Search 1: Successful projects in your area**
- What did they fix?
- What did they let float?
- Did they pivot from their initial parameter choices?

**Search 2: Failed or stalled projects**
- Look in discussion sections and preprints, where these often surface
- Did they over-constrain?
- What parameters trapped them?

**Search 3: Method papers**
- How did technology developers choose applications?
- Did they fix the tool and let applications emerge?
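
One way to start these three searches is to build PubMed queries for the NCBI E-utilities `esearch` endpoint. This sketch only constructs the URLs and makes no network calls; the helper names, the sample topic, and the keyword lists are illustrative assumptions to tune for your field.

```python
from urllib.parse import urlencode

ESEARCH = "https://eutils.ncbi.nlm.nih.gov/entrez/eutils/esearch.fcgi"

# Assumed keyword lists, one per search; adjust them for your area.
KEYWORDS = {
    "successful": [],  # topic only; judge success by reading
    "stalled": ["negative results", "limitations", "failed"],
    "methods": ["new method", "protocol", "platform"],
}


def build_query(topic: str, keywords: list[str]) -> str:
    """Hypothetical helper: match the topic and any keyword in title/abstract."""
    query = f'"{topic}"[tiab]'
    if keywords:
        clause = " OR ".join(f'"{word}"[tiab]' for word in keywords)
        query += f" AND ({clause})"
    return query


def esearch_url(query: str, retmax: int = 20) -> str:
    """Hypothetical helper: URL-encode the query for a JSON list of PMIDs."""
    params = {"db": "pubmed", "term": query, "retmax": retmax, "retmode": "json"}
    return f"{ESEARCH}?{urlencode(params)}"


for label, words in KEYWORDS.items():
    print(label, esearch_url(build_query("phase separation", words)))
```

The query strings from `build_query` can also be pasted directly into the PubMed search box. Keyword matching is a blunt filter for stalled projects, so expect to skim.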

**Your Searches:**
What specific papers should we analyze for parameter lessons?

## Output Deliverable

**2-Page Parameter Strategy Document**

### Page 1: Current State and Analysis

#### Parameter Inventory:
| Parameter | Current Status | Strategic Rationale | Flexibility |
|-----------|----------------|---------------------|-------------|
| System | Fixed: [X] | [Why] | Can float if: [condition] |
| Question | Floating: [Y,Z] | [Why] | Constrained by: [X] |
| Tool | [Status] | [Why] | [Contingency] |
| Application | [Status] | [Why] | [Contingency] |

#### Diagnostic Summary:
- **Fixed Parameters:** [Count and list]
- **Assessment:** ☐ Too Many (>2) / ☐ Just Right (1-2) / ☐ Too Few (0, or 1 that is very broad)
- **Primary Fixed Parameter:** [The one that matters most]
- **Reason for Fixation:** [Expertise/Passion/Resources/Other]

#### Goldilocks Test Results:
- Over-constrained indicators: [Yes/No to each test]
- Under-constrained indicators: [Yes/No to each test]
- Verdict: [Analysis]

### Page 2: Strategy and Contingencies

#### Recommended Parameter Strategy:

**Core Fixed Parameter:** [The one to keep]
- **Rationale:** [Why this one]
- **Your advantage:** [Expertise/access/passion]
- **Enables:** [What becomes possible]

**Parameters That Should Float:** [List]
- [Parameter 1]: [How to explore alternatives]
- [Parameter 2]: [How to explore alternatives]

#### If Core Assumptions Fail:

**Scenario 1: [Specific failure mode]**
- **Unfix:** [Which parameter to let float]
- **Alternative 1:** [New configuration]
- **Alternative 2:** [Another option]

**Scenario 2: [Another failure mode]**
- **Unfix:** [Which parameter]
- **Alternative 1:** [New configuration]
- **Alternative 2:** [Another option]

#### Project Ensemble:
```
Core Fixed: [X]

Possible Projects:
1. [X] + [A] + [B1] → [Outcome]
2. [X] + [A] + [B2] → [Outcome]
3. [X] + [C] + [B1] → [Outcome]

All share [X], but float other parameters
```
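
An ensemble like this is the core parameter paired with combinations of the floating options. The sketch below uses the template's placeholders; the function name and the `excluded` set (for combinations you rule out) are hypothetical.

```python
from itertools import product


def project_ensemble(core, floating, excluded=frozenset()):
    """Hypothetical helper: pair `core` with each combination of floating options."""
    return [(core, *combo) for combo in product(*floating) if combo not in excluded]


# Assumption: C + B2 is ruled out, since the template doesn't list it.
ensemble = project_ensemble("X", [["A", "C"], ["B1", "B2"]], excluded={("C", "B2")})

for number, project in enumerate(ensemble, start=1):
    print(f"{number}. {' + '.join(project)}")
# 1. X + A + B1
# 2. X + A + B2
# 3. X + C + B1
```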

#### Strategic Questions Answered:
1. **Quick prototype:** [How to test quickly]
2. **Team strengths:** [Who's good at what]
3. **Your passion:** [What energizes you]
4. **Competitive advantage:** [Your edge]

#### Historical Parallel:
[Example like Illumina where constraints drove innovation in your field]
- The constraint: [What seemed limiting]
- The innovation: [How people worked within it]
- Your application: [How this applies to your project]

## Practical Examples

### Example 1: GLP-1 T Cell Project (Over-Constrained)
- **Fixed:** GLP-1 delivery + T cell engineering
- **Problem:** Poor technique-application match
- **Solution:** Unfix one parameter
  - Fix delivery, float the solution (cell-based or not) → Better options emerge
  - Fix the T cell, float the payload → Better applications emerge

### Example 2: Drosophila Neurobiologist (Well-Constrained)
- **Fixed:** *Drosophila* nervous system
- **Floating:** Specific questions, methods
- **Works because:** Deep system expertise, many tools available
- **Enables:** Pursuing the most impactful questions as the field evolves

### Example 3: "Impactful Cell Engineering" (Under-Constrained)
- **Fixed:** Nothing specific
- **Problem:** Paralysis from too many options
- **Solution:** Fix one meaningful constraint
  - Option A: Fix CAR-T platform → Find best applications
  - Option B: Fix autoimmune disease → Find best cell engineering approach
  - Option C: Fix specific rare disease → Let methods emerge

## Key Principles to Remember

1. **Constraints Engender Creativity:** Limitations focus resourcefulness

2. **One Parameter Rule:** Fix one meaningful constraint, let others float

3. **Match to Your Strengths:** Fix the parameter where you have an advantage

4. **Technique-Application Match:** Don't force tools onto the wrong problems

5. **Flexibility = Resilience:** Floating parameters provide pivot options

6. **Historical Lesson:** Major innovations have emerged from working within constraints (Illumina short reads)

7. **Not Forever:** You can unfix parameters mid-project when you get stuck

## Warning Signs

**Over-Constrained (Too Many Fixed):**
- Project sounds like: "Use X to study Y in Z"
- When one assumption fails, everything fails
- You're attached to HOW more than WHAT
- You're forcing a technique-application match

**Under-Constrained (Too Few/Vague):**
- Statement is incredibly broad ("impactful work in...")
- Feeling paralyzed about where to start
- Avoiding commitment due to infinite options
- No clear next experimental step

**Well-Constrained:**
- One clear fixed parameter with good rationale
- Multiple paths within that constraint
- Energized by the focused challenge
- If one approach fails, alternatives exist

## Ready to Begin?

Let's start with Phase 1. Please provide:
1. Your current project description
2. List of what you think is fixed vs. floating
3. Your lab's core expertise
4. What aspect excites you most

Together we'll optimize your parameter strategy for maximum creativity and resilience.

---

*Remember: The right constraint is liberating, not limiting. It channels creativity into productive directions while maintaining flexibility for pivots.*
