# SKILL 5: Decision Tree Navigation ("The Altitude Dance")

## Overview
This skill teaches you to move fluidly between execution (Level 1: getting stuff done) and strategic evaluation (Level 2: critical thinking). Projects rarely unfold linearly; they require frequent course correction. Most trainees should spend MORE time on their project's decision tree than they currently do.

## Core Principle
**"Learn the altitude dance"**

Move back and forth frequently between:
- **Level 1:** Full immersion in experimental details or coding
- **Level 2:** Step back, clear your head, evaluate as if someone else did the work

You cannot work at both levels simultaneously. The key to navigating a project's decision tree is to alternate between them deliberately.

## Key Concepts

**Why Decision Trees Matter:**
Once you're in a project, the landscape changes:
- You've learned from initial experiments
- New papers have been published
- Technology has advanced
- Your assumptions have been tested

At any decision point, the plan you made 2 years ago is rarely the one to follow; by now there is usually a better alternative.

**The Altitude Levels:**
- **Level 1 (Ground Level):** Doing the work, troubleshooting, optimizing
- **Level 2 (Strategic Altitude):** What did we learn? What should we do next?
- **Level 3 (Field Altitude):** How does this fit into the broader landscape?
- **Level 4 (Career Altitude):** Is this the right use of my finite time?

**Common Failure Modes:**
1. **Stuck in Level 1:** Troubleshooting endlessly without reassessing the plan
2. **Only Level 2:** Strategizing brilliantly but never rolling up your sleeves
3. **No rhythm:** Switching randomly instead of deliberately
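
If you keep a rough log of your hours, the first two failure modes can be checked mechanically. This is a minimal sketch, assuming one `(level1_hours, level2_hours)` pair per week; the function `diagnose`, its thresholds (`max_gap`, `min_level1_share`), and the sample log are hypothetical and should be tuned to your own project.

```python
def diagnose(weeks, max_gap=2, min_level1_share=0.5):
    """Flag failure modes from (level1_hours, level2_hours) pairs, one per week.

    Both thresholds are illustrative assumptions, not established values.
    """
    flags = []

    # Longest run of working weeks with no Level 2 time; idle weeks are skipped.
    gap = longest_gap = 0
    for level1, level2 in weeks:
        if level2 > 0:
            gap = 0
        elif level1 > 0:
            gap += 1
        longest_gap = max(longest_gap, gap)
    if longest_gap > max_gap:
        flags.append("Stuck in Level 1")

    # Share of all logged hours spent doing hands-on work.
    level1_total = sum(level1 for level1, _ in weeks)
    total = level1_total + sum(level2 for _, level2 in weeks)
    if total > 0 and level1_total / total < min_level1_share:
        flags.append("Only Level 2")

    return flags


# Hypothetical log: three straight weeks without stepping back.
print(diagnose([(40, 0), (38, 0), (42, 0), (35, 2)]))  # ['Stuck in Level 1']
```

The third failure mode is left out because weekly totals cannot show whether a switch was deliberate.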

## Workflow

### Phase 1: Map Your Decision Tree

For your project, identify:
1. **Initial plan:** What was the intended path?
2. **Branch points:** Where might alternative paths emerge?
3. **Decision criteria:** What determines which branch to take?
4. **New information:** What could change the landscape?
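
One way to make these four items concrete is to write the tree down as data. In this sketch, each node is a step, each branch pairs a decision criterion with the step it leads to, the initial plan is listed first, and new information arrives as a dictionary of facts. `Node`, `current_path`, the fact names, and the example project are all hypothetical.

```python
from dataclasses import dataclass, field


@dataclass
class Node:
    """A project step (hypothetical structure)."""
    name: str
    # Branch points: (criterion, next step) pairs, checked in order.
    branches: list = field(default_factory=list)


def current_path(node, facts):
    """Follow the first branch whose criterion holds; stop when none does."""
    path = [node.name]
    while node.branches:
        chosen = next(
            (child for criterion, child in node.branches if criterion(facts)),
            None,
        )
        if chosen is None:
            break  # No criterion met: this is where a decision is still pending.
        node = chosen
        path.append(node.name)
    return path


# Hypothetical project; the fact names are assumptions for illustration.
tree = Node("run screen", [
    (lambda f: f["hits"] > 0, Node("validate hits")),  # initial plan
    (lambda f: f["larger_dataset"], Node("redo analysis")),  # alternative
])

print(current_path(tree, {"hits": 0, "larger_dataset": False}))  # ['run screen']
print(current_path(tree, {"hits": 0, "larger_dataset": True}))
# ['run screen', 'redo analysis']
```

Keeping criteria separate from facts means the same tree yields a different path when the landscape changes.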

### Phase 2: Establish Your Rhythm

**Recommended Schedule:**
- **Daily:** Level 1 work (experiments, coding, analysis)
- **Weekly:** Level 2 evaluation (1-2 hours, ideally Friday afternoon)
- **Monthly:** Level 3 field review (read new papers, attend seminars)
- **Quarterly:** Level 4 career check-in (with mentor)
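
To put this schedule on a calendar, each cadence needs a specific day. The sketch below keeps Level 2 on Fridays and assumes Level 1 runs Monday to Friday, Level 3 falls on the last Friday of the month, and Level 4 falls on the last Friday of a calendar quarter; the helper `levels_due` is hypothetical.

```python
from datetime import date, timedelta

FRIDAY = 4  # date.weekday(): Monday is 0, Sunday is 6


def levels_due(day):
    """Return the altitude levels scheduled on a given date."""
    if day.weekday() > FRIDAY:
        return []  # Assumption: weekends are off.
    levels = [1]
    if day.weekday() == FRIDAY:
        levels.append(2)
        # Assumption: the monthly review is on the month's last Friday,
        # i.e. the following Friday falls in a different month.
        if (day + timedelta(days=7)).month != day.month:
            levels.append(3)
            # Assumption: quarters end in March, June, September, December.
            if day.month % 3 == 0:
                levels.append(4)
    return levels


print(levels_due(date(2025, 3, 14)))  # [1, 2]
print(levels_due(date(2025, 3, 28)))  # [1, 2, 3, 4]
```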

**Level 2 Weekly Protocol:**
1. Clear your head (walk, coffee, change of scene)
2. Review what happened this week
3. Ask: What did we learn?
4. Ask: What should happen next?
5. Update decision tree
6. Plan next week's Level 1 work

### Phase 3: Decision Points

At each major branch point, pause Level 1 work and weigh your options from Level 2.

**Example: Genetic Screen Hits a Wall**

Instead of troubleshooting endlessly, consider:
- **Alternative 1:** Redo the computational analysis with a larger genome dataset
- **Alternative 2:** Use AlphaFold models to search for similar folds
- **Alternative 3:** Synthesize and test a larger candidate set (DNA synthesis is cheaper now)

**Framework:**
1. **Acknowledge the stuck point**
2. **Step to Level 2:** Evaluate with fresh eyes
3. **Consider:** What's newly possible? (technology, knowledge)
4. **Generate 3 alternatives**
5. **Decide:** Troubleshoot more vs. pursue alternative
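
Steps 4 and 5 can be sketched as a side-by-side comparison. The scoring rule here (probability of success times impact, divided by weeks of effort) is a simple expected-value heuristic assumed for illustration, not part of the framework itself; `Option`, `rank_options`, and every number are hypothetical placeholders for your own estimates.

```python
from typing import NamedTuple


class Option(NamedTuple):
    name: str
    p_success: float  # your estimate, between 0 and 1
    impact: float     # arbitrary scale, consistent across options
    weeks: float      # effort needed, greater than 0


def rank_options(troubleshoot, alternatives):
    """Rank troubleshooting against the alternatives, best score first."""
    if len(alternatives) < 3:
        raise ValueError("Generate 3 alternatives before deciding")
    # Assumed heuristic: expected impact per week of effort.
    return sorted(
        [troubleshoot, *alternatives],
        key=lambda o: o.p_success * o.impact / o.weeks,
        reverse=True,
    )


# Made-up estimates for the stalled genetic screen.
ranked = rank_options(
    Option("keep troubleshooting", 0.2, 8, 4),
    [
        Option("larger genome dataset", 0.5, 6, 3),
        Option("AlphaFold fold search", 0.4, 6, 2),
        Option("larger candidate set", 0.6, 8, 8),
    ],
)
print(ranked[0].name)  # AlphaFold fold search
```

The ranking is only as good as the estimates; its main value is forcing "troubleshoot more" to compete on the same terms as the alternatives.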

## Output: Decision Tree Map
- Visual map of your project's decision points
- Schedule for how often you update the map
- Criteria for each branch point
- Protocol for getting unstuck
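
The visual map and its branch criteria can live in one file that is easy to update. This is a minimal sketch, assuming Graphviz as the drawing tool (any diagramming tool would do); `to_dot` and the sample edges are hypothetical.

```python
def quote(text):
    """Wrap text in double quotes, escaping any embedded quotes for DOT."""
    return '"' + text.replace('"', '\\"') + '"'


def to_dot(edges):
    """Render (step, criterion, next_step) triples as a Graphviz digraph."""
    lines = ["digraph decision_tree {"]
    for step, criterion, next_step in edges:
        # Each criterion becomes the label on its branch.
        lines.append(
            f"  {quote(step)} -> {quote(next_step)} [label={quote(criterion)}];"
        )
    lines.append("}")
    return "\n".join(lines)


# Hypothetical branch points for illustration.
edges = [
    ("run screen", "hits found", "validate hits"),
    ("run screen", "no hits", "Level 2 review"),
]
print(to_dot(edges))
```

With Graphviz installed, save the output as `tree.dot` (a hypothetical filename) and render it with `dot -Tpng tree.dot -o tree.png`.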
