# SKILL 6: Adversity Response Planning ("The Adversity Feature")

## Overview
This skill helps you prepare for inevitable crises and reframe them as opportunities. The term "adversity feature" captures the mindset: like a "rock garden" on a mountain bike trail, adversity is not just an obstacle but a chance to build skill and improve your project.

## Core Principle
**"Capitalize on the 'adversity feature'"**

Adversity in a project is inevitable AND opportune:
- **Inevitable:** Almost every project suffers an existential crisis or takes a sharp turn
- **Opportune:** A crisis offers two valuable outcomes:
  1. You fix the problem AND upgrade the project at the same time
  2. You learn to reason your way out of trouble (the best growth opportunity)

## Key Concepts

**Why Adversity Is Inevitable:**
- Technology doesn't work as advertised
- Biological assumptions prove false
- You get scooped
- A key collaborator leaves
- Funding runs out
- Results don't support the hypothesis

**Why Adversity Is Opportune:**
- Forces you to think deeply about alternatives
- Removes sunk-cost bias (the original path is blocked anyway)
- Often leads to a better project than the original plan
- Develops critical problem-solving skills
- Makes you resourceful

**The Crisis Mindset:**
- **Wrong:** "This is a disaster that delays me"
- **Right:** "This is the crisis I've been waiting for—don't waste it"

## Workflow

### Phase 1: Anticipate Failure Modes

For your project, list likely adversity scenarios:
1. **Technical failures:** Method doesn't work, signal too low, etc.
2. **Biological surprises:** System behaves unexpectedly
3. **Competition:** Someone scoops you
4. **Resource issues:** Funding, equipment, access
5. **Timeline pressures:** The work takes longer than expected

For each scenario, estimate:
- Likelihood (Low/Medium/High)
- Impact if it happens (Low/Medium/High)
- When it might surface (Early/Mid/Late)
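
If you want to turn these ratings into a priority order, here is a minimal sketch. The 1-3 numeric scale, the likelihood × impact score, the tie-break toward earlier crises, the names `FailureMode` and `rank`, and the example scenarios are all assumptions for illustration; the skill itself only asks for the ratings.

```python
from dataclasses import dataclass

# Assumption: map the verbal ratings onto a simple ordinal scale.
LEVEL = {"Low": 1, "Medium": 2, "High": 3}
STAGE = {"Early": 0, "Mid": 1, "Late": 2}


@dataclass(frozen=True)
class FailureMode:  # hypothetical name
    name: str
    likelihood: str  # Low / Medium / High
    impact: str      # Low / Medium / High
    stage: str       # Early / Mid / Late

    @property
    def score(self) -> int:
        # Assumption: risk-matrix score = likelihood x impact (range 1-9).
        return LEVEL[self.likelihood] * LEVEL[self.impact]


def rank(modes: list) -> list:
    """Sort by score (highest first); break ties by what surfaces earliest."""
    return sorted(modes, key=lambda m: (-m.score, STAGE[m.stage]))


# Hypothetical scenarios and ratings.
modes = [
    FailureMode("Timeline overruns", "High", "Medium", "Late"),
    FailureMode("Scooped by competitor", "Low", "High", "Late"),
    FailureMode("Equipment access delayed", "Medium", "Low", "Early"),
    FailureMode("Signal too low", "High", "Medium", "Early"),
]

for m in rank(modes):
    print(m.score, m.stage, m.name)
# 6 Early Signal too low
# 6 Late Timeline overruns
# 3 Late Scooped by competitor
# 2 Early Equipment access delayed
```

Multiplying ordinal ratings is crude, so treat the ordering as a discussion starter rather than a measurement.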

### Phase 2: Upgrade Opportunities

For each high-likelihood or high-impact failure mode:

**Question 1: How could you fix this AND make the project better?**
- Not just: "Get it working"
- Instead: "Use this as an opportunity to improve the approach"

**Example: Your Cell Type Can't Be Isolated**
- Fix: Develop a new isolation method
- Upgrade: Make the method work for a whole class of cell types
- Result: A better project (a technology paper) plus the original biology

**Question 2: What skill would you develop by solving this?**
- Computational: Learn a new analysis method
- Technical: Master a challenging technique
- Conceptual: Reason through biological complexity
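
The selection rule for this phase is "high likelihood OR high impact". A small sketch of that filter, which opens a blank worksheet with both questions for each qualifying failure mode; the helper names, dictionary fields, and example ratings are hypothetical.

```python
QUESTIONS = (
    "How could you fix this AND make the project better?",
    "What skill would you develop by solving this?",
)


def needs_upgrade_plan(mode: dict) -> bool:  # hypothetical helper
    """True if either rating is High (OR, not AND)."""
    return mode["likelihood"] == "High" or mode["impact"] == "High"


def blank_worksheets(modes: list) -> dict:  # hypothetical helper
    """Map each qualifying crisis to its two unanswered questions."""
    return {
        m["name"]: {q: None for q in QUESTIONS}
        for m in modes
        if needs_upgrade_plan(m)
    }


# Hypothetical ratings.
modes = [
    {"name": "Cell type can't be isolated", "likelihood": "High", "impact": "Medium"},
    {"name": "Scooped by competitor", "likelihood": "Low", "impact": "High"},
    {"name": "Equipment access delayed", "likelihood": "Medium", "impact": "Low"},
]

sheets = blank_worksheets(modes)
print(len(sheets))  # 2
```

Using OR keeps rare but severe crises (such as being scooped) on the list, where an AND rule would drop them.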

### Phase 3: The Ensemble View

**Critical Insight:** You're not picking ONE project path; you're picking an ENSEMBLE of possible projects that share core elements.

**Your Project Ensemble:**
```
Core Theme: [What stays constant]

Path 1: [Original plan]
Path 2: [If assumption A fails]
Path 3: [If technical barrier B encountered]
Path 4: [If scooped on C]

All paths lead to impactful results, just different ones
```

This reframing is liberating: when adversity strikes, you're not failing. You're discovering which path in the ensemble you're actually on.
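
A back-of-the-envelope sketch of why an ensemble can be more robust than a single plan. It assumes that every path depends on the shared core, that paths succeed or fail independently once the core holds, and that you have the time to try each one. The function name and all probabilities are made up for illustration.

```python
from math import prod


def p_any_success(p_core: float, p_paths: list) -> float:  # hypothetical helper
    """P(core holds) x P(at least one path works, given the core holds).

    Assumption: paths are independent conditional on the shared core.
    """
    p_all_fail = prod(1 - p for p in p_paths)
    return p_core * (1 - p_all_fail)


# Hypothetical estimates, not data.
p_core = 0.9
paths = [0.4, 0.3, 0.3, 0.2]  # Path 1 (original plan) through Path 4

single = p_any_success(p_core, paths[:1])
ensemble = p_any_success(p_core, paths)

print(f"Original plan only: {single:.2f}")  # Original plan only: 0.36
print(f"Full ensemble: {ensemble:.2f}")     # Full ensemble: 0.69
```

In this toy model the result can never exceed `p_core`: extra paths cannot rescue a weak core theme, and paths that fail for the same reason add less than the formula suggests.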

### Phase 4: Historical Examples

**Example 1: PROTAC Discovery**
- **Original Plan:** Create PROTAC (proteolysis-targeting chimera) molecules to degrade a specific kinase
- **Crisis:** The molecules didn't degrade the intended target
- **Upgrade:** Test them systematically across the kinome
- **Result:** A better project (mapped the degradable kinome and showed that target engagement does not guarantee degradation)
- **Impact:** More influential than if the original plan had succeeded

**Example 2: Steroid Receptor Study**
- **Original Plan:** Identify THE receptor for a steroid
- **Crisis:** The steroid binds multiple receptors with different affinities
- **Upgrade:** Reframe the question: How does a finite receptor pool sense an effectively unlimited variety of lipids?
- **Result:** A combinatorial sensing model (like piano chords, where a few keys combine into many distinct sounds)
- **Impact:** More interesting than "receptor X binds steroid Y"
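
To make the chord analogy concrete, here is a toy sketch, not the model from the study. It assumes simple one-site binding, where occupancy = [L] / ([L] + Kd), and an arbitrary on/off threshold of 50% occupancy. The lipid names, receptor count, Kd values, and concentration are hypothetical.

```python
def occupancy(conc_nm: float, kd_nm: float) -> float:
    """Fraction of receptor bound, assuming one-site equilibrium binding."""
    return conc_nm / (conc_nm + kd_nm)


def chord(conc_nm: float, kds_nm: list, threshold: float = 0.5) -> tuple:
    """On/off pattern across receptors (assumed 50% occupancy cutoff)."""
    return tuple(int(occupancy(conc_nm, kd) >= threshold) for kd in kds_nm)


# Hypothetical Kd values (nM) for receptors R1, R2, R3.
KD = {
    "lipid_A": [10, 30, 5000],
    "lipid_B": [10, 5000, 30],
}

patterns = {name: chord(100, kds) for name, kds in KD.items()}
print(patterns["lipid_A"])  # (1, 1, 0)
print(patterns["lipid_B"])  # (1, 0, 1)

# n on/off receptors allow 2**n - 1 patterns with at least one receptor on.
n_receptors = 3
print(2**n_receptors - 1)  # 7
```

Both lipids look identical at R1, so asking for "THE receptor" cannot tell them apart, but the pattern across all three receptors can.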

## Output: Adversity Playbook

**Page 1: Anticipated Crises**

| Crisis | Likelihood | Impact | Timeline | Growth Opportunity |
|--------|-----------|--------|----------|-------------------|
| [Crisis 1] | H/M/L | H/M/L | Early/Mid/Late | [Skill developed] |
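
If you keep your crises in a structured list, this table can be regenerated whenever the ratings change. A minimal sketch, assuming one tuple per crisis in column order; the helper name and the example rows are hypothetical.

```python
HEADERS = ("Crisis", "Likelihood", "Impact", "Timeline", "Growth Opportunity")


def crisis_table(rows: list) -> str:  # hypothetical helper
    """Render crisis rows as a Markdown table."""

    def line(cells):
        # Escape pipes so cell text cannot break the table layout.
        return "| " + " | ".join(c.replace("|", "\\|") for c in cells) + " |"

    separator = "|" + "|".join("---" for _ in HEADERS) + "|"
    return "\n".join([line(HEADERS), separator, *(line(r) for r in rows)])


# Hypothetical entries.
crises = [
    ("Signal too low", "H", "M", "Early", "New analysis method"),
    ("Scooped by competitor", "L", "H", "Late", "Reframing the question"),
]

table = crisis_table(crises)
print(table)
```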

**Page 2: Upgrade Strategies**

For each high-priority crisis:
- **The Crisis:** [Description]
- **Fix Strategy:** [How to solve it]
- **Upgrade Strategy:** [How to make the project better while fixing it]
- **Alternative Path:** [New direction if the fix doesn't work]
- **Ensemble Position:** [How this fits in the project ensemble]

**Page 3: Resilience Rituals**
- **Weekly check-in:** Review what went wrong and what you learned
- **Monthly ensemble review:** Update the family of possible projects
- **Crisis protocol:** When a major setback hits, take 2 days to think before acting
- **Growth tracking:** Document skills developed through adversity
