# SKILL 7: Problem Inversion Strategies ("Turn It On Its Head")

## Overview
This skill provides three concrete strategies for navigating around obstacles by reframing problems. When stuck, instead of pushing harder on the current approach, try inverting the problem.

## Core Principle
**"Turn a problem on its head"**

Three powerful strategies:
1. **Unfix parameters** (covered in Skill 4, applied here in crisis)
2. **Can't achieve goal A? Achieve comparable goal B**
3. **"I have the answer; what is the question?"**

## Strategy 1: Unfix Parameters (In Crisis Mode)

**When to Use:** Run-of-the-mill execution issues, such as a technical barrier that stalls the project midway

**Approach:** Let a "sacred" fixed parameter float

**Example from Lectures:**
- **Stuck:** Spatial transcriptomics of antigen-presenting cell (APC)-T cell interactions in the tumor microenvironment
- **All fixed:** Technique (spatial transcriptomics), cell types (APC and T cell), context (tumor microenvironment)
- **Inversion:**
  - Unfix technique → What else could measure these interactions?
  - Unfix cell types → What other interactions matter in tumors?
  - Unfix context → Where else do APC-T interactions matter?

**Your Application:**
For each fixed parameter in your project:
- What if this floated?
- What alternatives exist?
- Which would be easier/faster/more informative?
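The questions above can be sketched as a small enumeration: hold every parameter fixed except one, and list the project variants that result. The fixed values come from the lecture example; the alternatives and the helper name `unfix_one` are assumptions for illustration only.

```python
# Fixed parameters from the lecture example.
fixed = {
    "technique": "spatial transcriptomics",
    "cell types": "APC-T cell",
    "context": "tumor microenvironment",
}

# ASSUMPTION: hypothetical alternatives; replace with your own brainstorm.
alternatives = {
    "technique": ["multiplexed imaging", "co-culture assay"],
    "cell types": ["macrophage-tumor cell"],
    "context": ["lymph node", "chronic infection"],
}


def unfix_one(fixed, alternatives):
    """Hypothetical helper: return (floated parameter, variant) pairs."""
    variants = []
    for param, options in alternatives.items():
        for option in options:
            if option != fixed[param]:  # skip the current plan itself
                # Copy the plan and change only the floated parameter.
                variants.append((param, {**fixed, param: option}))
    return variants


variants = unfix_one(fixed, alternatives)
for param, plan in variants:
    print(f"Unfix {param}: {plan}")
```

Floating one parameter at a time keeps each variant close to the original project, so it stays clear which constraint was causing the block.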

## Strategy 2: Comparable Goal Substitution

**When to Use:** Existential threats to the project (the original goal can't be achieved)

**Approach:** Achieve a different goal of comparable or greater value

**Mindset Shift:**
- **Wrong:** "I failed to do X"
- **Right:** "The world needs Y instead, which I CAN do"

**Example from Lectures: PROTAC (Proteolysis-Targeting Chimera) Story**
- **Goal A (Failed):** Degrade a specific therapeutic target
- **Goal B (Achieved):** Map which kinases ARE degradable
- **Value:** B is more impactful than A (it yields a general principle and validates the method)
- **Learning:** Target engagement ≠ degradation; binding a target does not guarantee it is degraded (important discovery)

**Framework:**
1. **Original goal:** [What you wanted]
2. **Why it failed:** [Specific reason]
3. **What CAN you do with current data/tools:** [Capabilities]
4. **Comparable goals:**
   - Option 1: [Different but related goal]
   - Option 2: [Another alternative]
   - Option 3: [Yet another]
5. **Which is most valuable:** [Analysis]
6. **How to frame it:** [Communication strategy]
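Steps 2 through 4 of this framework can be sketched as a set comparison: list what each goal needs, then check it against what you can do now. The two PROTAC goals come from the lecture example; the third goal, all requirement and capability labels, and the helper name `triage_goals` are assumptions, not details from the original project.

```python
# ASSUMPTION: hypothetical capabilities available today.
capabilities = {"degrader compounds", "kinase-wide readout"}

# ASSUMPTION: hypothetical requirements for each goal.
goals = {
    "Degrade a specific therapeutic target": {"degrader compounds", "degradable target"},
    "Map which kinases are degradable": {"degrader compounds", "kinase-wide readout"},
    "Redesign the degrader": {"degrader compounds", "medicinal chemistry"},
}


def triage_goals(goals, capabilities):
    """Hypothetical helper: split goals into reachable and blocked."""
    reachable, blocked = [], {}
    for goal, needs in goals.items():
        missing = needs - capabilities  # requirements you cannot meet yet
        if missing:
            blocked[goal] = sorted(missing)
        else:
            reachable.append(goal)
    return reachable, blocked


reachable, blocked = triage_goals(goals, capabilities)
print("Reachable now:", reachable)
print("Blocked by:", blocked)
```

The `blocked` entries name why a goal fails (step 2), and the `reachable` list supplies candidates (step 4). Judging which candidate is most valuable is still up to you.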

## Strategy 3: Answer Seeking Question

**When to Use:** End-of-project challenges (interpretation, framing, application)

**Approach:** You got an answer, but not to your original question. What question DOES your data answer?

**Mindset Shift:**
- **Wrong:** "This doesn't answer my question"
- **Right:** "What interesting question does this answer?"

**Example from Lectures: Steroid Receptor**
- **Original Question:** What is THE receptor for this steroid?
- **Answer Obtained:** The steroid binds multiple receptors with different affinities
- **Problem:** The original question can't be answered (there is no single receptor)
- **Inversion:** "What question does this answer?"
- **New Question:** How does a finite receptor pool sense a practically unlimited variety of lipids?
- **Answer:** Combinatorial sensing (each lipid's binding pattern across receptors is a unique "chord")
- **Impact:** More interesting than the intended finding
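A minimal sketch of the "chord" idea, assuming simple one-site binding where occupancy is `C / (C + Kd)`. The lipid names, dissociation constants, concentration, and three-level binning are all invented for illustration and are not data from the lecture.

```python
# ASSUMPTION: invented Kd values (nM) for 4 lipids across 3 receptors.
kd_nm = {
    "lipid_A": (1, 100, 1000),
    "lipid_B": (1, 10, 1000),
    "lipid_C": (100, 10, 1),
    "lipid_D": (100, 100, 1),
}
CONC_NM = 10  # ASSUMPTION: same concentration for every lipid
LEVELS = 3    # ASSUMPTION: cell resolves low (0), medium (1), high (2)


def chord(kds, conc=CONC_NM, levels=LEVELS):
    """Hypothetical helper: binned occupancy of each receptor."""
    # Occupancy is below 1, so each bin falls in 0..levels-1.
    return tuple(int(levels * conc / (conc + kd)) for kd in kds)


chords = {lipid: chord(kds) for lipid, kds in kd_nm.items()}

# Number of distinct signals each receptor gives when read alone.
per_receptor = [len(set(column)) for column in zip(*chords.values())]

print(chords["lipid_B"])          # (2, 1, 0)
print(per_receptor)               # [2, 2, 2]
print(len(set(chords.values())))  # 4
```

In this toy case each receptor alone separates the lipids into only two groups, while the combined pattern identifies all four. With `R` receptors and `L` resolvable levels there are up to `L ** R` patterns, so capacity grows exponentially with the size of the pool.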

**Framework:**
1. **Original question:** [What you asked]
2. **Data obtained:** [What you actually found]
3. **Why it doesn't answer:** [The mismatch]
4. **What DOES the data show clearly:** [Solid findings]
5. **What questions could these answer:**
   - Question 1: [Option]
   - Question 2: [Option]
   - Question 3: [Option]
6. **Which is most interesting:** [Assessment]
7. **How to reframe paper/project:** [New framing]

## Workflow

### Phase 1: Identify Your Obstacle
- **Type:** Technical / Biological / Competitive / Interpretive
- **Severity:** Run-of-the-mill / Existential / End-stage
- **Description:** [What's blocking you]

### Phase 2: Select Strategy

| Severity | Typical Situation | Recommended Strategy |
|----------|-------------------|---------------------|
| Run-of-the-mill | Technical barrier, mid-project | Strategy 1 (Unfix parameters) |
| Existential | Can't achieve original goal | Strategy 2 (Comparable goal) |
| End-stage | Have data, unclear what it means | Strategy 3 (Answer seeking question) |
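The selection step can be sketched as a lookup from the Phase 1 severity to a strategy, following each strategy's "When to Use" line. The helper name `select_strategy` and the strict one-to-one mapping are assumptions; a real obstacle may fit more than one strategy.

```python
# ASSUMPTION: exactly one starting strategy per severity label.
STRATEGY_BY_SEVERITY = {
    "run-of-the-mill": "Strategy 1 (Unfix parameters)",
    "existential": "Strategy 2 (Comparable goal)",
    "end-stage": "Strategy 3 (Answer seeking question)",
}


def select_strategy(severity):
    """Hypothetical helper: map a severity label to a starting strategy."""
    key = severity.strip().lower()  # tolerate case and stray whitespace
    if key not in STRATEGY_BY_SEVERITY:
        raise ValueError(f"Unknown severity: {severity!r}")
    return STRATEGY_BY_SEVERITY[key]


print(select_strategy("Existential"))  # Strategy 2 (Comparable goal)
```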

### Phase 3: Apply Strategy

Work through the relevant framework above with your specific situation.

### Phase 4: Evaluate Alternatives

For each alternative generated, ask:
- **Scientific value:** How interesting is this?
- **Feasibility:** How hard is it to execute?
- **Timeline:** How long will it take?
- **Impact:** How does this compare to the original plan?
- **Your advantage:** Do you still have an edge here?
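One way to compare alternatives side by side is a weighted average over these five criteria. This is a sketch only: weighted scoring is not prescribed by the skill, and the weights, 1-5 scores, candidate names, and helper name `weighted_score` are assumptions.

```python
# ASSUMPTION: hypothetical weights; adjust to your priorities.
WEIGHTS = {"value": 3, "feasibility": 2, "timeline": 1, "impact": 3, "advantage": 1}

# ASSUMPTION: invented 1-5 scores where higher is always better
# (timeline 5 = fastest; impact 3 = on par with the original plan).
candidates = {
    "original plan": {"value": 4, "feasibility": 1, "timeline": 1, "impact": 3, "advantage": 3},
    "unfixed technique": {"value": 3, "feasibility": 4, "timeline": 3, "impact": 3, "advantage": 2},
    "comparable goal": {"value": 4, "feasibility": 4, "timeline": 4, "impact": 4, "advantage": 3},
}


def weighted_score(scores, weights=WEIGHTS):
    """Hypothetical helper: weighted mean of the criterion scores."""
    total = sum(weights[c] * scores[c] for c in weights)
    return total / sum(weights.values())


# Sort candidate names from highest to lowest score.
ranking = sorted(candidates, key=lambda name: weighted_score(candidates[name]), reverse=True)
for name in ranking:
    print(f"{name}: {weighted_score(candidates[name]):.1f}")
# comparable goal: 3.9
# unfixed technique: 3.1
# original plan: 2.7
```

Keeping the original plan in the comparison gives a baseline. If the ranking flips under small changes to the weights, treat the top candidates as tied and decide on judgment.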

## Output: Problem Inversion Analysis

**Page 1: Current Situation**
- **Obstacle:** [Clear description]
- **Why you're stuck:** [Root cause]
- **Original plan:** [What you intended]
- **Current capability:** [What you CAN do]

**Page 2: Strategy Applications**

**Strategy 1 (Unfix Parameters):**

| Fixed Parameter | If This Floated | Alternative Approaches | Assessment |
|-----------------|-----------------|------------------------|------------|
| [Param 1] | [Consequences] | [Options] | [Value] |

**Strategy 2 (Comparable Goals):**

| Original Goal | Why It Failed | Comparable Goal | Value Assessment |
|---------------|---------------|-----------------|------------------|
| [Goal A] | [Reason] | [Goal B] | [Compare impact] |

**Strategy 3 (Answer → Question):**
- **Data obtained:** [What you have]
- **Question 1 it could answer:** [Option 1]
- **Question 2 it could answer:** [Option 2]
- **Question 3 it could answer:** [Option 3]
- **Most interesting:** [Selection + reasoning]

**Page 3: Recommended Path**
- **Selected strategy:** [1, 2, or 3]
- **New direction:** [Specific plan]
- **Why this is better:** [Not just "it works" but "it's more interesting"]
- **Communication approach:** [How to frame this pivot]
- **Timeline:** [New schedule]
