# SKILL 8: Integration and Synthesis

## Overview
This final individual skill synthesizes the outputs of Skills 1-7 into a coherent project plan and communication strategy. You'll create a complete package that demonstrates thoughtful problem selection and rigorous planning.

## Core Principle
**"Tell a compelling story with your choices"**

Humans love stories. Your project should have:
- **Setting:** Background and problem framing
- **Problem statement:** Clear, general enough to be interesting, specific enough to be distinctive
- **New idea/approach:** Your angle (perturbation, measurement, or theory; logic vs. technology)
- **Iteration:** Loop of "we wondered X → did Y → found Z → interpreted as W"
- **Conclusion:** What we learned and/or what's now possible
- **Passion:** Authentic enthusiasm

## Workflow

### Phase 1: Gather Your Skill Outputs

Collect your completed documents:
- ☐ Skill 1: Problem Ideation Document
- ☐ Skill 2: Risk Assessment Matrix
- ☐ Skill 3: Impact Assessment Document
- ☐ Skill 4: Parameter Strategy Document
- ☐ Skill 5: Decision Tree Map
- ☐ Skill 6: Adversity Playbook
- ☐ Skill 7: Problem Inversion Analysis (if applicable)

### Phase 2: Create Narrative Arc

**Story Structure for Your Project:**

**1. Setting (Background)**
- What's known in the field?
- What's the gap or opportunity?
- Why does this matter?

**2. Problem Statement**
- General enough: connects to broad principle
- Specific enough: distinctive and tractable
- Your framing from Skill 1

**3. Your Approach**
- Perturbation/Measurement/Theory
- Logic vs. Technology
- What's novel about your angle (from Skill 1)
- How your optimization function shapes the approach (from Skill 3)

**4. Strategy**
- Fixed vs. floating parameters (from Skill 4)
- Decision points mapped out (from Skill 5)
- Risk mitigation built in (from Skill 2)
- Adversity contingencies (from Skill 6)

**5. Why You**
- Your competitive advantage
- Lab expertise
- Your passion and alignment
- Timeline and resources

### Phase 3: Communication Formats

**Format 1: 3-Slide, 5-Minute Presentation**

**Slide 1: The Opportunity**
- Setting and problem statement
- One key figure or schematic
- Why this matters (optimization function)

**Slide 2: Your Approach**
- New idea/angle
- Key experiments or analyses
- What makes this feasible
- Decision tree highlights

**Slide 3: Impact and Timeline**
- What you'll learn or enable
- Success metrics
- Timeline with milestones
- Your advantage

**Slide Design Tips:**
- Minimal text (bullets are fine here)
- Strong visuals
- Tell a story; don't catalog facts
- Let your passion show through

**Format 2: 1-Page Written Summary**

- **Paragraph 1:** Setting and problem (2-3 sentences)
- **Paragraph 2:** Your approach and novelty (3-4 sentences)
- **Paragraph 3:** Why it will work: risk mitigation and your advantage (2-3 sentences)
- **Paragraph 4:** Impact and timeline (2-3 sentences)

**Total:** ~250-300 words that could serve as an abstract or summary
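
To check a draft against these targets, a minimal sketch like the one below may help. The sentence ranges and word total come from this format; the function names are hypothetical, and it assumes paragraphs are separated by blank lines and sentences end in `.`, `!`, or `?`.

```python
import re

SENTENCE_RANGES = [(2, 3), (3, 4), (2, 3), (2, 3)]  # Paragraphs 1-4
WORD_RANGE = (250, 300)  # Target total length


def count_sentences(paragraph):
    """Hypothetical helper: rough sentence count."""
    # Assumption: a sentence ends at ., !, or ? followed by whitespace or
    # the end of the text, so abbreviations like "vs." inflate the count.
    return len(re.findall(r"[.!?](?=\s|$)", paragraph.strip()))


def check_summary(text):
    """Hypothetical helper: list the ways a draft misses the targets."""
    # Assumption: paragraphs are separated by blank lines.
    paragraphs = [p for p in re.split(r"\n\s*\n", text.strip()) if p.strip()]
    issues = []
    if len(paragraphs) != len(SENTENCE_RANGES):
        issues.append(
            f"expected {len(SENTENCE_RANGES)} paragraphs, found {len(paragraphs)}"
        )
    # Compare each paragraph that exists with its sentence range.
    for i, (para, (low, high)) in enumerate(zip(paragraphs, SENTENCE_RANGES), 1):
        n = count_sentences(para)
        if not low <= n <= high:
            issues.append(f"paragraph {i}: expected {low}-{high} sentences, found {n}")
    words = len(text.split())  # Whitespace-separated tokens
    if not WORD_RANGE[0] <= words <= WORD_RANGE[1]:
        issues.append(f"expected {WORD_RANGE[0]}-{WORD_RANGE[1]} words, found {words}")
    return issues


for issue in check_summary("Too short. Only two sentences."):
    print(issue)
# expected 4 paragraphs, found 1
# expected 250-300 words, found 5
```

Treat the flags as prompts to reread, not hard rules: the targets are approximate, and the check says nothing about whether the story is compelling.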

**Format 3: 1-Minute Elevator Pitch**

**Structure:**
- "I'm working on [problem] because [why it matters]."
- "Current approaches are limited by [gap]."
- "My angle is [approach], which is novel because [what's new]."
- "This will [impact], and I have [advantage]."

**Practice until:** The pitch sounds natural, passionate, and memorable
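
One way to draft the pitch and see whether it fits in a minute is to fill the four-line structure and estimate speaking time. This is a rough sketch: the function names and example project are hypothetical, and the rate of 150 words per minute is an assumption you should replace with your own pace.

```python
# The four pitch lines, with one named slot per bracketed placeholder.
TEMPLATE = (
    "I'm working on {problem} because {why}. "
    "Current approaches are limited by {gap}. "
    "My angle is {approach}, which is novel because {novelty}. "
    "This will {impact}, and I have {advantage}."
)
WORDS_PER_MINUTE = 150  # Assumption: adjust to your own speaking rate


def build_pitch(**slots):
    """Hypothetical helper: fill the template (KeyError if a slot is missing)."""
    return TEMPLATE.format(**slots)


def speaking_seconds(text, wpm=WORDS_PER_MINUTE):
    """Hypothetical helper: estimate spoken duration from the word count."""
    return 60 * len(text.split()) / wpm


# Hypothetical project, for illustration only.
pitch = build_pitch(
    problem="how cells at a wound edge choose a direction",
    why="it shapes how tissue repairs itself",
    gap="snapshots that miss the dynamics",
    approach="live imaging paired with local perturbation",
    novelty="it tests cause rather than correlation",
    impact="show which cues steer migration",
    advantage="a lab set up for live imaging",
)
seconds = speaking_seconds(pitch)
print(pitch)
print(f"~{seconds:.0f} s spoken; fits in one minute: {seconds <= 60}")
```

If the filled template runs well under a minute, spend the remaining time on one concrete example or on pauses rather than on extra claims.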

### Phase 4: Integration Document

**Complete Project Plan Integrating All Skills:**

**Section 1: Problem Selection Rationale**
- How you generated this idea (Skill 1 intuition pumps)
- Why this problem matters (Skill 3 optimization function)
- Your competitive advantage

**Section 2: Risk Management**
- Assumption analysis table (Skill 2)
- Go/no-go experiments
- Timeline with checkpoints
- Mitigation strategies

**Section 3: Execution Strategy**
- Fixed vs. floating parameters (Skill 4)
- Decision tree navigation plan (Skill 5)
- Adversity response protocols (Skill 6)
- Project ensemble (alternative paths)

**Section 4: Communication Plan**
- Presentation (3-slide deck)
- Written summary (1 page)
- Elevator pitch (1 minute)
- Key messages for different audiences

**Section 5: Career Alignment**
- How this fits your trajectory
- Skills you'll develop
- Network you'll build
- Next steps after this project

## Output: Complete Project Package

**Document 1: Integrated Project Plan (4-6 pages)**
- Sections 1-5 from Phase 4
- References to individual skill outputs
- Timeline and milestones
- Resource requirements

**Document 2: Communication Materials**
- 3-slide presentation
- 1-page summary
- Elevator pitch script
- Talking points for different audiences

**Document 3: Living Documents**
- Decision tree (to update regularly)
- Risk assessment (to review quarterly)
- Adversity playbook (to consult in a crisis)
- Parameter strategy (to revisit if stuck)

## Key Principles

1. **Integration, Not Duplication:** Each skill output serves a purpose in the whole
2. **Story Over Catalog:** Communicate choices, not just facts
3. **Passion Matters:** Authentic enthusiasm is persuasive
4. **Living Plan:** The plan evolves; revisit it quarterly
5. **Alignment:** Project, values, and career fit together
6. **Preparation:** You've thought through contingencies
7. **Communication:** You can pitch this clearly to anyone

## Ready to Synthesize

With all skills complete, you now have a comprehensive, rigorous approach to problem selection and project planning. Choosing and planning the right problem is the highest-leverage work you can do in science.
