# SKILL 9: Meta-Framework - Complete Problem Selection Workflow

## Overview
This meta-skill orchestrates the complete problem selection process, guiding users through Skills 1-8 systematically and iteratively. Use it when a user needs end-to-end support, from ideation through execution planning, with integrated literature searches and a coherent set of documents.

## When to Use This Skill

**Use Skill 9 (Complete Workflow) when:**
- Starting a new project from scratch
- Making a major project pivot or reframe
- Preparing a grant/fellowship application that requires systematic planning
- Preparing for a thesis committee meeting
- Planning a startup company
- Seeking a comprehensive, documented problem selection process

**Use Individual Skills when:**
- Working at a specific stage (e.g., you only need a risk assessment)
- Seeking a quick consultation on one aspect
- Updating one component of an existing plan
- Teaching or learning one concept

## The Complete Workflow

### Overview of the Journey

```
START: Vague idea or area of interest
    ↓
[SKILL 1] → Problem Ideation Document
    ↓
[SKILL 2] → Risk Assessment Matrix
    ↓
[SKILL 3] → Impact Assessment Document
    ↓
[SKILL 4] → Parameter Strategy Document
    ↓
[SKILL 5] → Decision Tree Map
    ↓
[SKILL 6] → Adversity Playbook
    ↓
[SKILL 7] → Problem Inversion Analysis (if needed)
    ↓
[SKILL 8] → Integrated Project Plan + Communication Materials
    ↓
END: Comprehensive, rigorous project ready to execute
```

**Estimated Time:**
- **Intensive:** 1 week of focused work (full-time)
- **Distributed:** 4-6 weeks with other commitments
- **With iterations:** Add 50% more time

**You'll invest time once to save years of potential missteps.**
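
To sanity-check your own schedule, you can add up the per-phase estimates from the Phase-by-Phase Workflow headings. This is a minimal sketch, assuming "~1 week" means 5 working days; Phase 1 has no stated estimate and is left out. The names `PHASE_DAYS` and `total_days` are hypothetical.

```python
# (min_days, max_days) per phase, taken from the phase headings.
# Assumption: "~1 week" for Phase 2 counts as 5 working days.
PHASE_DAYS = {
    "Phase 2: Ideation": (5, 5),
    "Phase 3: Risk Analysis": (3, 5),
    "Phase 4: Impact Assessment": (2, 3),
    "Phase 5: Parameter Strategy": (2, 3),
    "Phase 6: Decision Tree Planning": (2, 2),
    "Phase 7: Adversity Preparation": (2, 2),
    "Phase 8: Problem Inversion Toolkit": (1, 1),
    "Phase 9: Integration and Synthesis": (3, 5),
}
ITERATION_FACTOR = 1.5  # "Add 50% more time"


def total_days(phases, iterate=False):
    """Hypothetical helper: return (min, max) total working days."""
    factor = ITERATION_FACTOR if iterate else 1
    low = sum(lo for lo, _ in phases.values())
    high = sum(hi for _, hi in phases.values())
    return low * factor, high * factor


print(total_days(PHASE_DAYS))                # (20, 26)
print(total_days(PHASE_DAYS, iterate=True))  # (30.0, 39.0)
```

Under these assumptions, a single pass takes roughly 4-5 working weeks, which fits the distributed pace. The intensive pace means compressing every phase.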

## Phase-by-Phase Workflow

### Phase 1: Preparation (Before Starting)

**Gather Your Context:**
1. **Your background:**
   - Research area/field
   - Current position (grad student, postdoc, PI, etc.)
   - Lab expertise and resources
   - Timeline constraints

2. **Your starting point:**
   - Vague area of interest?
   - Specific problem in mind?
   - Must build on existing work?
   - Starting completely fresh?

3. **Your goals:**
   - Publication target (journal tier, timeline)?
   - Degree requirement (thesis chapter)?
   - Funding application?
   - Startup foundation?
   - Career development?

**Set Expectations:**
- This process will challenge your assumptions
- You may discover your initial idea needs major revision
- That's the point: better to find out now than after 2 years
- Intellectual honesty is required; this only works if you're rigorous

### Phase 2: Ideation (Skill 1) - ~1 week

**What We'll Do:**
1. Understand your context and constraints
2. Work through relevant intuition pumps
3. Avoid common ideation traps
4. Generate 2-3 project ideas
5. Run a preliminary literature search to calibrate scope
6. Select the most promising idea
7. Create Problem Ideation Document (2 pages)

**Literature Integration Point 1:**
- Search PubMed for precedents and adjacent work
- Assess generality of problem
- Identify methodological advances
- Determine competition level

**Deliverable:**
- Problem Ideation Document with core idea and initial analysis
- List of 10-15 key papers
- Preliminary assessment of novelty and feasibility

**Checkpoint:** Do you have a clear, specific idea that excites you? If not, iterate on intuition pumps.

### Phase 3: Risk Analysis (Skill 2) - ~3-5 days

**What We'll Do:**
1. Extract ALL assumptions from your idea
2. Categorize each assumption (biological vs. technical)
3. Score each assumption (risk 1-5, where 5 is highest; time to test)
4. Identify high-risk assumptions that read out late (take a long time to test)
5. Design go/no-go experiments
6. Develop mitigation strategies
7. Create Risk Assessment Matrix (2 pages)

**Literature Integration Point 2:**
- Search for technical precedents (has the method worked before?)
- Find biological evidence (what's known about your system?)
- Identify benchmarks (success rates, effect sizes)
- Assess timeline realism

**Deliverable:**
- Complete assumption analysis table
- Top 3 high-risk assumptions with mitigation plans
- Go/no-go experiment designs
- Revised timeline with decision points

**Checkpoint:** Is your risk profile acceptable? If any risk-5 assumption takes more than 2 years to test, return to Skill 1 to reframe.
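
One way to keep the Risk Assessment Matrix sortable is sketched here. It assumes time to test is recorded in months and that ties in risk are broken by the later readout. The class, function names, and example assumptions are all hypothetical.

```python
from dataclasses import dataclass


@dataclass
class Assumption:
    text: str
    kind: str            # "biological" or "technical"
    risk: int            # 1 (low) to 5 (high)
    months_to_test: int  # assumption: time to test is tracked in months


def top_risks(assumptions, n=3):
    """Highest risk first; among equals, the later readout first."""
    ranked = sorted(
        assumptions,
        key=lambda a: (a.risk, a.months_to_test),
        reverse=True,
    )
    return ranked[:n]


def needs_reframe(assumptions):
    """Checkpoint: any risk-5 assumption more than 2 years (24 months) out."""
    return any(a.risk == 5 and a.months_to_test > 24 for a in assumptions)


# Hypothetical entries, for illustration only.
matrix = [
    Assumption("Target is expressed in the tissue", "biological", 2, 1),
    Assumption("Assay is sensitive enough", "technical", 4, 6),
    Assumption("Effect reproduces in vivo", "biological", 5, 30),
    Assumption("Construct can be delivered", "technical", 4, 3),
]

for a in top_risks(matrix):
    print(a.risk, a.months_to_test, a.text)
print(needs_reframe(matrix))  # True
```

The three entries returned by `top_risks` are the natural candidates for mitigation plans and go/no-go experiments.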

### Phase 4: Impact Assessment (Skill 3) - ~2-3 days

**What We'll Do:**
1. Categorize your project type
2. Select the appropriate optimization function
3. Score your project on both axes of that function
4. Compare to benchmarks
5. Articulate value system alignment
6. Develop communication strategy
7. Create Impact Assessment Document (2 pages)

**Literature Integration Point 3:**
- Identify high-impact exemplars in your field
- Analyze their framing and evaluation
- Benchmark your potential impact
- Understand field expectations

**Deliverable:**
- Clear optimization function selection
- Self-assessment on both axes with justification
- Comparative analysis vs. alternatives
- Communication strategy for different audiences

**Checkpoint:** Does your project score MEDIUM-HIGH on at least one axis? If not, return to Skill 1 to find a higher-impact angle.
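
The same checkpoint can be applied to your alternatives. This sketch uses the Low/Medium/High scale from Skill 3 and reads "MEDIUM-HIGH" as above MEDIUM, since Skill 3 treats both axes at LOW-MEDIUM as a problem; the axes are whichever pair your optimization function defines. The names and candidate scores are hypothetical.

```python
from enum import IntEnum


class Score(IntEnum):
    # Low/Medium/High scale for each axis, as in Skill 3.
    LOW = 1
    MEDIUM = 2
    HIGH = 3


def passes_checkpoint(axis_1, axis_2):
    """Pass when at least one axis scores above MEDIUM."""
    return max(axis_1, axis_2) > Score.MEDIUM


# Hypothetical candidates mapped to their (axis 1, axis 2) scores.
candidates = {
    "Idea A": (Score.HIGH, Score.LOW),
    "Idea B": (Score.LOW, Score.LOW),
    "Idea C": (Score.MEDIUM, Score.MEDIUM),
}

shortlist = [name for name, axes in candidates.items() if passes_checkpoint(*axes)]
print(shortlist)  # ['Idea A']
```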

### Phase 5: Parameter Strategy (Skill 4) - ~2-3 days

**What We'll Do:**
1. Inventory all project parameters
2. Identify which are fixed vs. floating
3. Assess whether you're over- or under-constrained
4. Select the strategic parameter(s) to fix
5. Plan flexibility for contingencies
6. Create Parameter Strategy Document (2 pages)

**Literature Integration Point 4:**
- How did successful projects handle parameters?
- What parameter choices led to breakthroughs?
- What over-constraints caused failures?

**Deliverable:**
- Complete parameter inventory
- Strategic rationale for fixed/floating decisions
- Flexibility matrix for contingencies
- Project ensemble (family of related projects)

**Checkpoint:** Have you fixed 1-2 meaningful parameters while maintaining flexibility? If the plan is too rigid, let more parameters float.
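
A parameter inventory can be as simple as a table of fixed vs. floating flags. This minimal sketch applies the 1-2 fixed parameter target; the parameter names and the `assess_constraints` helper are hypothetical.

```python
def assess_constraints(inventory):
    """Hypothetical helper: return (verdict, list of fixed parameters)."""
    fixed = [name for name, state in inventory.items() if state == "fixed"]
    if not fixed:
        return "under-constrained", fixed
    if len(fixed) > 2:
        return "over-constrained", fixed
    return "balanced", fixed


# Hypothetical inventory; replace with your own project's parameters.
inventory = {
    "biological question": "fixed",
    "model system": "fixed",
    "technique": "fixed",
    "readout": "floating",
}
print(assess_constraints(inventory)[0])  # over-constrained

# Let one parameter float and re-check.
inventory["technique"] = "floating"
print(assess_constraints(inventory)[0])  # balanced
```

The count is only a first screen: whether the fixed parameters are meaningful is still your judgment call.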

### Phase 6: Decision Tree Planning (Skill 5) - ~2 days

**What We'll Do:**
1. Map your project's decision tree
2. Identify major branch points
3. Set criteria for each decision
4. Establish a rhythm between Level 1 (execution) and Level 2 (strategic evaluation)
5. Create protocols for getting unstuck
6. Create Decision Tree Map (1-2 pages)

**No major literature search here** (unless you identify specific decision points needing technical information)

**Deliverable:**
- Visual decision tree
- Decision criteria at each branch
- Schedule for Level 2 evaluations
- Protocol for course correction

**Checkpoint:** Have you planned for regular strategic evaluation, not just execution?
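
If you want the Decision Tree Map in a form that is easy to update, one option is a small nested structure. This sketch prints the tree and flags branch points that still lack a decision criterion. The `Node` class, both helpers, and the example tree are hypothetical.

```python
from dataclasses import dataclass, field


@dataclass
class Node:
    label: str
    criterion: str = ""                           # how this decision gets made
    branches: dict = field(default_factory=dict)  # outcome -> child Node


def render(node, depth=0, outcome=""):
    """Return the tree as a list of indented text lines."""
    line = "  " * depth + (f"[{outcome}] " if outcome else "") + node.label
    if node.criterion:
        line += f" (decide by: {node.criterion})"
    lines = [line]
    for result, child in node.branches.items():
        lines.extend(render(child, depth + 1, result))
    return lines


def missing_criteria(node):
    """List branch points (nodes with children) that have no criterion yet."""
    found = [node.label] if node.branches and not node.criterion else []
    for child in node.branches.values():
        found.extend(missing_criteria(child))
    return found


# Hypothetical tree, for illustration only.
tree = Node("Pilot assay", "signal above control", {
    "go": Node("Scale up screen"),
    "no-go": Node("Switch readout", branches={
        "works": Node("Resume screen"),
        "fails": Node("Reframe project"),
    }),
})

print("\n".join(render(tree)))
print(missing_criteria(tree))  # ['Switch readout']
```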

### Phase 7: Adversity Preparation (Skill 6) - ~2 days

**What We'll Do:**
1. Anticipate likely failure modes
2. For each, identify an upgrade opportunity
3. Map your project ensemble
4. Create crisis response protocols
5. Create Adversity Playbook (2-3 pages)

**Literature Integration Point 5:**
- Historical examples of productive pivots
- How did others capitalize on adversity?
- What second-generation projects emerged from failures?

**Deliverable:**
- Anticipated crisis catalog
- Upgrade strategies for each
- Project ensemble map
- Resilience rituals and protocols

**Checkpoint:** Are you prepared to see adversity as opportunity? Have you planned how to upgrade, not just fix?

### Phase 8: Problem Inversion Toolkit (Skill 7) - ~1 day

**What We'll Do:**
1. Review the three inversion strategies from Skill 7
2. Pre-plan applications for your likely obstacles
3. Create Problem Inversion Analysis (1-2 pages)

**This is preparatory:** you may not need it now, but when a crisis hits, you'll have the framework ready.

**Deliverable:**
- Strategy 1 application planned
- Strategy 2 options identified
- Strategy 3 alternative questions brainstormed
- Quick-reference guide for crisis

**Checkpoint:** Do you have concrete strategies for inverting problems when stuck?

### Phase 9: Integration and Synthesis (Skill 8) - ~3-5 days

**What We'll Do:**
1. Review all outputs from Skills 1-7
2. Create cohesive narrative
3. Develop communication materials:
   - 3-slide presentation
   - 1-page summary
   - 1-minute elevator pitch
4. Write integrated project plan (4-6 pages)
5. Create living documents for ongoing use

**Literature Integration Point 6:**
- Final references for integrated plan
- Key papers for each section
- Communication examples from field leaders

**Deliverable:**
- Complete Integrated Project Plan (4-6 pages)
- 3-slide presentation deck
- 1-page written summary
- Elevator pitch script
- Living documents (decision tree, risk matrix, etc.)

**Checkpoint:** Can you communicate your project compellingly in 1 minute, 5 minutes, and 1 page? Do all pieces fit together coherently?

## Iteration and Refinement

### When to Iterate

**Red Flags That Require Going Back:**

**From Skill 2 (Risk):**
- Any risk-5 assumption more than 2 years from being tested → Return to Skill 1 (reframe problem)
- More than 3 assumptions scored risk 4-5 → Return to Skill 1 (simplify or change approach)

**From Skill 3 (Impact):**
- Score LOW on both axes → Return to Skill 1 (find higher-impact angle)
- Optimization function mismatch → Return to Skill 1 (reframe problem)

**From Skill 4 (Parameters):**
- More than 2 fixed parameters → Return to Skill 1 (over-constrained)
- Zero fixed parameters → Return to Skill 1 (under-constrained)

**From Skills 5-6:**
- No clear decision points → Return to Skill 4 (need more flexibility)
- Every failure mode is existential → Return to Skill 2 (too risky)
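
Taken together, these red flags form a small routing table. The sketch here encodes them in one pass, assuming time to test is tracked in months; the `Status` fields, the `red_flags` helper, and the example values are hypothetical.

```python
from dataclasses import dataclass


@dataclass
class Status:
    risks: list                  # (risk score, months to test) per assumption
    axis_scores: tuple           # e.g. ("LOW", "HIGH")
    optimization_mismatch: bool
    fixed_parameters: int
    decision_points: int
    existential: list            # one bool per anticipated failure mode


def red_flags(s):
    """Return (skill to return to, reason) for every triggered red flag."""
    flags = []
    # Skill 2 (Risk); assumption: 2 years = 24 months.
    if any(risk == 5 and months > 24 for risk, months in s.risks):
        flags.append((1, "reframe problem"))
    if sum(risk >= 4 for risk, _ in s.risks) > 3:
        flags.append((1, "simplify or change approach"))
    # Skill 3 (Impact)
    if all(score == "LOW" for score in s.axis_scores):
        flags.append((1, "find higher-impact angle"))
    if s.optimization_mismatch:
        flags.append((1, "optimization function mismatch"))
    # Skill 4 (Parameters)
    if s.fixed_parameters > 2:
        flags.append((1, "over-constrained"))
    if s.fixed_parameters == 0:
        flags.append((1, "under-constrained"))
    # Skills 5-6; an empty failure-mode list does not trigger the flag.
    if s.decision_points == 0:
        flags.append((4, "need more flexibility"))
    if s.existential and all(s.existential):
        flags.append((2, "too risky"))
    return flags


# Hypothetical project status.
status = Status(
    risks=[(5, 12), (4, 6), (2, 1)],
    axis_scores=("LOW", "HIGH"),
    optimization_mismatch=False,
    fixed_parameters=3,
    decision_points=0,
    existential=[True, False],
)
print(red_flags(status))  # [(1, 'over-constrained'), (4, 'need more flexibility')]
```

When several flags fire, returning to the lowest-numbered skill first is a reasonable default, since later skills build on its output.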

### Iteration Protocol

**Major Revision Needed:**
1. **Pause and acknowledge:** The process is working; it caught a problem
2. **Return to the indicated skill:** Usually Skill 1 or 2
3. **Bring forward what you learned:** Don't start from scratch
4. **Run the revised idea through the workflow again:** It goes faster the second time
5. **Accept multiple iterations:** Better than spending years on the wrong project

**Minor Refinement:**
1. **Update specific document:** E.g., adjust parameter strategy
2. **Check downstream effects:** Does this change anything else?
3. **Update integration document:** Keep everything coherent
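
For the downstream check, a conservative rule is to re-read every document produced after the one you changed. This minimal sketch assumes the linear Skill 1-8 order is the only dependency; `review_queue` is a hypothetical helper.

```python
# Skill number -> document it produces, in workflow order.
DOCUMENTS = {
    1: "Problem Ideation Document",
    2: "Risk Assessment Matrix",
    3: "Impact Assessment Document",
    4: "Parameter Strategy Document",
    5: "Decision Tree Map",
    6: "Adversity Playbook",
    7: "Problem Inversion Analysis",
    8: "Integrated Project Plan",
}


def review_queue(changed_skills):
    """Documents downstream of the earliest change, excluding those already edited.

    Assumption: each document may depend on any earlier one.
    """
    earliest = min(changed_skills)
    return [
        name
        for skill, name in DOCUMENTS.items()
        if skill > earliest and skill not in changed_skills
    ]


# Example: the parameter strategy (Skill 4) was adjusted.
print(review_queue({4}))
```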

## Literature Integration Strategy

### Overall PubMed Approach

**Throughout the workflow, use PubMed strategically:**

1. **Skill 1 (Ideation):** Assess generality, find precedents, gauge competition
2. **Skill 2 (Risk):** Technical feasibility, biological evidence, benchmarks
3. **Skill 3 (Impact):** Field exemplars, evaluation frameworks, benchmarks
4. **Skill 4 (Parameters):** Successful parameter choices, cautionary tales
5. **Skill 6 (Adversity):** Productive pivots, upgrade examples
6. **Skill 8 (Integration):** Communication models, comprehensive references

**Search Strategy:**
- Start broad (field overview)
- Get specific (your exact approach)
- Look adjacent (related systems/methods)
- Find benchmarks (what's the state of the art?)
- Identify competition (who else is doing this?)
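
The five search steps can be sketched as PubMed queries sent through NCBI's E-utilities `esearch` endpoint. The endpoint URL, the field tags (`[tiab]`, `[pt]`, `[dp]`), the helper names, and the example terms are not part of this framework; treat them as one possible setup and check them against the NCBI documentation.

```python
import json
from urllib.parse import urlencode
from urllib.request import urlopen

# Assumption: searching via NCBI E-utilities rather than the web interface.
ESEARCH = "https://eutils.ncbi.nlm.nih.gov/entrez/eutils/esearch.fcgi"


def build_queries(system, method, adjacent, since_year):
    """Hypothetical helper: one query per step of the search strategy."""
    sys_q, met_q = f'"{system}"[tiab]', f'"{method}"[tiab]'
    return {
        "broad": f"{sys_q} AND review[pt]",
        "specific": f"{sys_q} AND {met_q}",
        "adjacent": f'"{adjacent}"[tiab] AND {met_q}',
        "benchmarks": f"{met_q} AND (benchmark[tiab] OR comparison[tiab])",
        # Recent papers on the exact approach, as a proxy for competition.
        "competition": f"{sys_q} AND {met_q} AND {since_year}:3000[dp]",
    }


def esearch_url(term, retmax=20):
    """Build the request URL with the query URL-encoded."""
    params = {"db": "pubmed", "term": term, "retmode": "json", "retmax": retmax}
    return f"{ESEARCH}?{urlencode(params)}"


def search(term, retmax=20):
    """Return (total hit count, list of PMIDs). Requires network access."""
    with urlopen(esearch_url(term, retmax), timeout=30) as response:
        result = json.load(response)["esearchresult"]
    return int(result["count"]), result["idlist"]


# Placeholder terms; substitute your own system and method.
queries = build_queries("organoid", "CRISPR screen", "spheroid", 2023)
for step, term in queries.items():
    print(step, esearch_url(term))
```

Calling `search(queries["competition"])` gives a rough sense of how crowded the approach is. NCBI rate-limits E-utilities requests, so space out repeated calls.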

**Papers to Track:**
- ~10-15 key papers from Skill 1
- ~5-10 technical papers from Skill 2
- ~5-10 impact exemplars from Skill 3
- ~5 parameter lessons from Skill 4
- ~3-5 pivot examples from Skill 6
- **Total: ~30-50 papers** (your foundation)
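
A quick tally can show which skills still need reading. This sketch uses the per-skill targets from the list; the `shortfall` helper and the collected counts are hypothetical.

```python
# (min, max) papers per skill, from the list of papers to track.
TARGETS = {
    "Skill 1": (10, 15),
    "Skill 2": (5, 10),
    "Skill 3": (5, 10),
    "Skill 4": (5, 5),
    "Skill 6": (3, 5),
}


def shortfall(collected):
    """Hypothetical helper: papers still needed to reach each minimum."""
    gaps = {}
    for skill, (low, _) in TARGETS.items():
        missing = low - collected.get(skill, 0)
        if missing > 0:
            gaps[skill] = missing
    return gaps


# Hypothetical counts partway through the workflow.
print(shortfall({"Skill 1": 12, "Skill 2": 3, "Skill 3": 5}))
# {'Skill 2': 2, 'Skill 4': 5, 'Skill 6': 3}
```

The per-skill targets add up to 28-45 papers.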

## Final Deliverable Package

### What You'll Have at the End

**Core Documents (Organized Folder):**
1. `01_Problem_Ideation.pdf` (2 pages, Skill 1)
2. `02_Risk_Assessment.pdf` (2 pages, Skill 2)
3. `03_Impact_Assessment.pdf` (2 pages, Skill 3)
4. `04_Parameter_Strategy.pdf` (2 pages, Skill 4)
5. `05_Decision_Tree.pdf` (1-2 pages, Skill 5)
6. `06_Adversity_Playbook.pdf` (2-3 pages, Skill 6)
7. `07_Problem_Inversion.pdf` (1-2 pages, Skill 7)
8. `08_Integrated_Plan.pdf` (4-6 pages, Skill 8)

**Communication Materials:**
- `Presentation_3slides.pptx`
- `Summary_1page.pdf`
- `Elevator_Pitch.txt`

**Living Documents (for ongoing use):**
- `Decision_Tree.pdf` (update monthly)
- `Risk_Matrix.xlsx` (update quarterly)
- `Adversity_Playbook.pdf` (consult in crisis)
- `Parameter_Strategy.pdf` (revisit if stuck)

**Reference Library:**
- `Key_Papers.pdf` (annotated bibliography, 30-50 papers)
- Organized by: Ideation / Technical / Impact / Pivots

**Total: ~20-25 pages of documentation + supporting materials**
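
To see what is still missing from the package, a short completeness check may help. The file names come from the lists in this section; the subfolder names and the `missing_deliverables` helper are assumptions for illustration.

```python
import tempfile
from pathlib import Path

# Assumption: one subfolder per category (folder names are hypothetical).
EXPECTED = {
    "core": [
        "01_Problem_Ideation.pdf", "02_Risk_Assessment.pdf",
        "03_Impact_Assessment.pdf", "04_Parameter_Strategy.pdf",
        "05_Decision_Tree.pdf", "06_Adversity_Playbook.pdf",
        "07_Problem_Inversion.pdf", "08_Integrated_Plan.pdf",
    ],
    "communication": [
        "Presentation_3slides.pptx", "Summary_1page.pdf", "Elevator_Pitch.txt",
    ],
    "living": [
        "Decision_Tree.pdf", "Risk_Matrix.xlsx",
        "Adversity_Playbook.pdf", "Parameter_Strategy.pdf",
    ],
    "references": ["Key_Papers.pdf"],
}


def missing_deliverables(root):
    """Map each subfolder to the expected files that do not exist yet."""
    root = Path(root)
    missing = {}
    for folder, names in EXPECTED.items():
        absent = [n for n in names if not (root / folder / n).is_file()]
        if absent:
            missing[folder] = absent
    return missing


# Demo in a throwaway directory containing only the bibliography.
with tempfile.TemporaryDirectory() as tmp:
    (Path(tmp) / "references").mkdir()
    (Path(tmp) / "references" / "Key_Papers.pdf").touch()
    report = missing_deliverables(tmp)

print(list(report))  # ['core', 'communication', 'living']
```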

## Using Your Outputs

### For Different Purposes

**Grant/Fellowship Applications:**
- Start with Integrated Plan (Skill 8)
- Include specific aims from Ideation (Skill 1)
- Show risk mitigation from Risk Assessment (Skill 2)
- Demonstrate impact from Impact Assessment (Skill 3)
- Draw the timeline from Decision Tree (Skill 5)

**Thesis Committee Meetings:**
- Present 3-slide deck (Skill 8)
- Walk through decision tree (Skill 5)
- Discuss risk mitigation (Skill 2)
- Show parameter flexibility (Skill 4)
- Demonstrate thoughtful planning

**Lab Meetings:**
- Use elevator pitch (Skill 8)
- Show decision tree updates (Skill 5)
- Discuss latest adversity and response (Skill 6)
- Get input on parameter strategy (Skill 4)

**Collaborator Conversations:**
- Share 1-page summary (Skill 8)
- Highlight where their expertise fits (Skill 4)
- Show risk mitigation plan (Skill 2)
- Discuss impact potential (Skill 3)

**Personal Reflection:**
- Quarterly: Review Decision Tree (Skill 5), update milestones
- After setbacks: Consult Adversity Playbook (Skill 6)
- When stuck: Use Problem Inversion (Skill 7)
- Annually: Review the full workflow, consider new projects

## Maintenance and Updates

### Living Documents Protocol

**Monthly:**
- Update Decision Tree (Skill 5)
- Log adversities and responses (Skill 6)
- Note new papers or competition
- Adjust timeline if needed

**Quarterly:**
- Review Risk Matrix (Skill 2) - mark assumptions tested
- Reassess Impact (Skill 3) - has evaluation changed?
- Check Parameter Strategy (Skill 4) - still optimal?
- Update Integrated Plan (Skill 8) - keep current

**Annually:**
- Complete workflow review
- Consider new projects with fresh Skill 1 ideation
- Archive old project docs
- Extract lessons learned
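
The three cadences nest: a quarterly review also includes that month's tasks, and an annual review includes both. This minimal sketch assumes months are counted from the start of project execution; `tasks_due` is a hypothetical helper.

```python
# Interval in months -> tasks, abbreviated from the protocol.
CADENCE = {
    1: ["Update Decision Tree", "Log adversities and responses",
        "Note new papers or competition", "Adjust timeline if needed"],
    3: ["Review Risk Matrix", "Reassess Impact",
        "Check Parameter Strategy", "Update Integrated Plan"],
    12: ["Complete workflow review", "Consider new projects",
         "Archive old project docs", "Extract lessons learned"],
}


def tasks_due(month):
    """Tasks due at the end of a given month (assumption: month 1 = first month)."""
    return [
        task
        for interval, tasks in CADENCE.items()
        if month % interval == 0
        for task in tasks
    ]


print(len(tasks_due(1)), len(tasks_due(6)), len(tasks_due(12)))  # 4 8 12
```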

## Success Metrics

### How Do You Know This Worked?

**Immediate Indicators:**
- Clearer project vision than before
- Honest assessment of risks
- Contingency plans for failures
- Compelling communication materials
- Alignment between project and values
- Confidence in problem choice

**6-Month Indicators:**
- Major decisions made faster (have framework)
- Adversity handled productively (used playbook)
- No existential crises (risks were mitigated)
- Regular Level 2 evaluation happening
- Project staying on track or pivoting smartly

**2-Year Indicators:**
- Published results or strong progress
- Avoided dead-end projects
- Multiple high-quality options at decision points
- Skills developed as planned
- Career trajectory aligned with goals
- Time well spent (the ultimate measure)

## Key Principles of the Meta-Framework

1. **Systematic > Ad Hoc:** The process ensures nothing is forgotten
2. **Iterative > Linear:** Expect to loop back; that's a good sign
3. **Documented > Mental:** Writing forces clarity
4. **Integrated > Fragmented:** All skills connect
5. **Living > Static:** Update as you learn
6. **Thoughtful > Fast:** Time invested now saves years later
7. **Honest > Optimistic:** Rigor protects against wishful thinking
8. **Prepared > Surprised:** Anticipate adversity
9. **Flexible > Rigid:** Parameters float when needed
10. **Passionate > Obligatory:** Alignment matters

## Getting Started

### First Steps

**This Week:**
1. Block time on your calendar (1-2 hours to start)
2. Gather your context (background, goals, constraints)
3. Begin Skill 1 (Intuition Pumps)
4. Let me know your starting point

**This Month:**
1. Work through Skills 1-4 (foundation)
2. Share the results with your mentor for an alignment check
3. Iterate if major changes are needed
4. Complete Skills 5-8 (execution planning)

**This Quarter:**
1. Begin project execution with living documents
2. Monthly decision tree updates
3. Quarterly risk assessment reviews
4. Log adversities and responses

**This Year:**
1. Execute planned project
2. Use frameworks when stuck
3. Update living documents
4. Evaluate process and refine

## Ready to Begin?

The complete meta-framework is substantial, but each step builds on the last. You'll move through:
- ~2 weeks of intensive planning
- Comprehensive documentation
- Clear decision criteria
- Communication materials
- Living documents for ongoing guidance

**Most importantly:** You'll KNOW you're working on a well-chosen problem with rigorous planning. That confidence is priceless.

Let's start with Skill 1. Are you ready to begin?

---

*Remember: The highest-leverage work in science is choosing the right problem. This meta-framework ensures you spend your finite time wisely. The investment in systematic planning pays dividends for years.*

