---
name: scvi-tools
description: Deep learning for single-cell analysis using scvi-tools. This skill should be used when users need (1) data integration and batch correction with scVI/scANVI, (2) ATAC-seq analysis with PeakVI, (3) CITE-seq multi-modal analysis with totalVI, (4) multiome RNA+ATAC analysis with MultiVI, (5) spatial transcriptomics deconvolution with DestVI, (6) label transfer and reference mapping with scANVI/scArches, (7) RNA velocity with veloVI, or (8) any deep learning-based single-cell method. Triggers include mentions of scVI, scANVI, totalVI, PeakVI, MultiVI, DestVI, veloVI, sysVI, scArches, variational autoencoder, VAE, batch correction, data integration, multi-modal, CITE-seq, multiome, reference mapping, latent space.
---

# scvi-tools Deep Learning Skill

This skill guides deep learning-based single-cell analysis with scvi-tools, a Python library of probabilistic models for single-cell omics data built on PyTorch and AnnData.

## How to Use This Skill

1. Identify the appropriate workflow from the model/workflow tables below
2. Read the corresponding reference file for detailed steps and code
3. Use scripts in `scripts/` to avoid rewriting common code
4. For installation or GPU issues, consult `references/environment_setup.md`
5. For debugging, consult `references/troubleshooting.md`

## When to Use This Skill

- When scvi-tools, scVI, scANVI, or related models are mentioned
- When deep learning-based batch correction or integration is needed
- When working with multi-modal data (CITE-seq, multiome)
- When reference mapping or label transfer is required
- When analyzing ATAC-seq or spatial transcriptomics data
- When learning latent representations of single-cell data

## Model Selection Guide

| Data Type | Model | Primary Use Case |
|-----------|-------|------------------|
| scRNA-seq | **scVI** | Unsupervised integration, differential expression (DE), imputation |
| scRNA-seq + labels | **scANVI** | Label transfer, semi-supervised integration |
| CITE-seq (RNA+protein) | **totalVI** | Multi-modal integration, protein denoising |
| scATAC-seq | **PeakVI** | Chromatin accessibility analysis |
| Multiome (RNA+ATAC) | **MultiVI** | Joint modality analysis |
| Spatial + scRNA reference | **DestVI** | Cell type deconvolution |
| scRNA-seq (spliced + unspliced) | **veloVI** | RNA velocity, transcriptional dynamics |
| Cross-technology scRNA-seq | **sysVI** | Batch correction across systems (e.g., species, protocols) |
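
The names in this table differ from the Python class names, and not every model lives in `scvi.model`. The sketch below maps each name to a class and imports it on demand. `MODEL_CLASSES` and `load_model_class` are hypothetical names, and the module locations are assumptions for a recent scvi-tools release; the `scvi.external` entries in particular depend on the installed version.

```python
import importlib

# Assumed (module, class) locations; check them against the installed version
MODEL_CLASSES = {
    "scVI": ("scvi.model", "SCVI"),
    "scANVI": ("scvi.model", "SCANVI"),
    "totalVI": ("scvi.model", "TOTALVI"),
    "PeakVI": ("scvi.model", "PEAKVI"),
    "MultiVI": ("scvi.model", "MULTIVI"),
    "DestVI": ("scvi.model", "DestVI"),
    "veloVI": ("scvi.external", "VELOVI"),  # Assumption: absent in older releases
    "sysVI": ("scvi.external", "SysVI"),  # Assumption: absent in older releases
}


def load_model_class(name, registry=MODEL_CLASSES):
    """Hypothetical helper: import and return the class registered for `name`."""
    module_name, class_name = registry[name]
    module = importlib.import_module(module_name)
    try:
        return getattr(module, class_name)
    except AttributeError as err:
        # The module imported, but this version does not define the class
        raise ImportError(f"{module_name} has no class {class_name}") from err
```

For example, `load_model_class("totalVI")` should return `scvi.model.TOTALVI`. An `ImportError` usually points to a version mismatch; see `references/environment_setup.md`.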

## Workflow Reference Files

| Workflow | Reference File | Description |
|----------|---------------|-------------|
| Environment Setup | `references/environment_setup.md` | Installation, GPU, version info |
| Data Preparation | `references/data_preparation.md` | Formatting data for any model |
| scRNA Integration | `references/scrna_integration.md` | scVI/scANVI batch correction |
| ATAC-seq Analysis | `references/atac_peakvi.md` | PeakVI for accessibility |
| CITE-seq Analysis | `references/citeseq_totalvi.md` | totalVI for protein+RNA |
| Multiome Analysis | `references/multiome_multivi.md` | MultiVI for RNA+ATAC |
| Spatial Deconvolution | `references/spatial_deconvolution.md` | DestVI spatial analysis |
| Label Transfer | `references/label_transfer.md` | scANVI reference mapping |
| scArches Mapping | `references/scarches_mapping.md` | Query-to-reference mapping |
| Batch Correction | `references/batch_correction_sysvi.md` | sysVI for strong cross-technology batch effects |
| RNA Velocity | `references/rna_velocity_velovi.md` | veloVI dynamics |
| Troubleshooting | `references/troubleshooting.md` | Common issues and solutions |

## CLI Scripts

These modular scripts cover common workflows. Chain them together or modify them as needed.

### Pipeline Scripts

| Script | Purpose | Usage |
|--------|---------|-------|
| `prepare_data.py` | QC, filtering, highly variable gene (HVG) selection | `python scripts/prepare_data.py raw.h5ad prepared.h5ad --batch-key batch` |
| `train_model.py` | Train any scvi-tools model | `python scripts/train_model.py prepared.h5ad results/ --model scvi` |
| `cluster_embed.py` | Neighbors, UMAP, Leiden | `python scripts/cluster_embed.py adata.h5ad results/` |
| `differential_expression.py` | DE analysis | `python scripts/differential_expression.py model/ adata.h5ad de.csv --groupby leiden` |
| `transfer_labels.py` | Label transfer with scANVI | `python scripts/transfer_labels.py ref_model/ query.h5ad results/` |
| `integrate_datasets.py` | Multi-dataset integration | `python scripts/integrate_datasets.py results/ data1.h5ad data2.h5ad` |
| `validate_adata.py` | Check data compatibility | `python scripts/validate_adata.py data.h5ad --batch-key batch` |

### Example Workflow

```bash
# 1. Validate input data
python scripts/validate_adata.py raw.h5ad --batch-key batch --suggest

# 2. Prepare data (QC, HVG selection)
python scripts/prepare_data.py raw.h5ad prepared.h5ad --batch-key batch --n-hvgs 2000

# 3. Train model
python scripts/train_model.py prepared.h5ad results/ --model scvi --batch-key batch

# 4. Cluster and visualize
python scripts/cluster_embed.py results/adata_trained.h5ad results/ --resolution 0.8

# 5. Differential expression
python scripts/differential_expression.py results/model results/adata_clustered.h5ad results/de.csv --groupby leiden
```
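
From step 3 on, each step reads the output of earlier steps, so a failure should stop the chain. A minimal sketch of the same five commands driven from Python, assuming the working directory contains `scripts/`. `build_pipeline` and `run_pipeline` are hypothetical helpers; the flags and file names come from the workflow above.

```python
import subprocess
import sys


def build_pipeline(raw="raw.h5ad", out="results", batch_key="batch"):
    """Hypothetical helper: return the argument list for each workflow step."""
    prepared = "prepared.h5ad"
    return [
        ["scripts/validate_adata.py", raw, "--batch-key", batch_key, "--suggest"],
        ["scripts/prepare_data.py", raw, prepared,
         "--batch-key", batch_key, "--n-hvgs", "2000"],
        ["scripts/train_model.py", prepared, f"{out}/",
         "--model", "scvi", "--batch-key", batch_key],
        ["scripts/cluster_embed.py", f"{out}/adata_trained.h5ad", f"{out}/",
         "--resolution", "0.8"],
        ["scripts/differential_expression.py", f"{out}/model",
         f"{out}/adata_clustered.h5ad", f"{out}/de.csv", "--groupby", "leiden"],
    ]


def run_pipeline(steps):
    """Hypothetical helper: run steps in order with the current interpreter."""
    for step in steps:
        # check=True raises here if a step exits with a non-zero status
        subprocess.run([sys.executable, *step], check=True)
```

Call `run_pipeline(build_pipeline())` for a full run, or slice the list (`build_pipeline()[3:]`) to redo clustering and DE without retraining.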

### Python Utilities

The `scripts/model_utils.py` module provides importable functions for custom workflows:

| Function | Purpose |
|----------|---------|
| `prepare_adata()` | Data preparation (QC, HVG, layer setup) |
| `train_scvi()` | Train scVI or scANVI |
| `evaluate_integration()` | Compute integration metrics |
| `get_marker_genes()` | Extract DE markers |
| `save_results()` | Save model, data, plots |
| `auto_select_model()` | Suggest best model |
| `quick_clustering()` | Neighbors + UMAP + Leiden |
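
The table omits parameters, so check each signature before calling a function. One way to do this, sketched below, is to parse the file instead of importing it, which avoids loading its dependencies. `list_signatures` is a hypothetical helper; it assumes Python 3.9+ (for `ast.unparse`) and that the utilities are plain top-level functions.

```python
import ast
from pathlib import Path


def list_signatures(path="scripts/model_utils.py"):
    """Hypothetical helper: map public top-level function names to signatures."""
    # Parse the source without executing it
    tree = ast.parse(Path(path).read_text(encoding="utf-8"))
    return {
        node.name: f"{node.name}({ast.unparse(node.args)})"
        for node in tree.body
        # Assumption: utilities are top-level `def`s; skip underscore-prefixed names
        if isinstance(node, ast.FunctionDef) and not node.name.startswith("_")
    }
```

For example, `list_signatures()["train_scvi"]` returns the parameter list and defaults of `train_scvi()` as written in the file.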

## Critical Requirements

1. **Raw counts required**: scvi-tools models require integer count data
   ```python
   adata.layers["counts"] = adata.X.copy()  # Before normalization
   scvi.model.SCVI.setup_anndata(adata, layer="counts")
   ```

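2. **HVG selection**: Keep 2000-4000 highly variable genes; the `seurat_v3` flavor expects raw counts and needs the `scikit-misc` package
   ```python
   import scanpy as sc

   sc.pp.highly_variable_genes(adata, n_top_genes=2000, batch_key="batch", layer="counts", flavor="seurat_v3")
   adata = adata[:, adata.var["highly_variable"]].copy()  # Copy so the subset is not a view
   ```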

3. **Batch information**: For integration, set `batch_key` to the `adata.obs` column that identifies each cell's batch
   ```python
   import scvi
   scvi.model.SCVI.setup_anndata(adata, layer="counts", batch_key="batch")
   ```
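
The three requirements can be combined into one guarded scVI run. This is a minimal sketch, assuming `adata.X` is an in-memory dense array or CSR/CSC matrix that has not yet been normalized. `looks_like_counts`, `fit_scvi`, the sample size, and the `X_scVI` key are illustrative choices, not the implementation in `scripts/model_utils.py`.

```python
from itertools import islice


def looks_like_counts(values, n_check=10_000):
    """Hypothetical heuristic: are the first non-zero values positive integers?"""
    nonzero = (v for v in values if v != 0)
    sample = [float(v) for v in islice(nonzero, n_check)]  # Assumed sample size
    return bool(sample) and all(v > 0 and v.is_integer() for v in sample)


def fit_scvi(adata, batch_key="batch", n_hvgs=2000):
    """Hypothetical helper: check inputs, select HVGs, and train scVI."""
    # Assumption: sparse X stores values in .data; dense X iterates via .flat
    values = adata.X.data if hasattr(adata.X, "nnz") else adata.X.flat
    if not looks_like_counts(values):
        raise ValueError("adata.X does not look like raw integer counts")
    if batch_key not in adata.obs:
        raise KeyError(f"adata.obs has no column {batch_key!r}")

    # Import the heavy dependencies only after the cheap checks pass
    import scanpy as sc
    import scvi

    adata = adata.copy()  # Leave the caller's object unchanged
    adata.layers["counts"] = adata.X.copy()
    sc.pp.highly_variable_genes(
        adata, n_top_genes=n_hvgs, batch_key=batch_key,
        layer="counts", flavor="seurat_v3", subset=True,
    )
    # Register the data after subsetting so the model sees the final gene set
    scvi.model.SCVI.setup_anndata(adata, layer="counts", batch_key=batch_key)
    model = scvi.model.SCVI(adata)
    model.train()
    adata.obsm["X_scVI"] = model.get_latent_representation()  # Assumed key name
    return adata, model
```

The check tests values rather than dtype because raw counts are often stored as floats. It only samples the matrix, so treat it as a quick guard alongside `validate_adata.py`.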

## Quick Decision Tree

```
Need to integrate scRNA-seq data?
├── Have cell type labels? → scANVI (references/label_transfer.md)
└── No labels? → scVI (references/scrna_integration.md)

Have multi-modal or ATAC data?
├── CITE-seq (RNA + protein)? → totalVI (references/citeseq_totalvi.md)
├── Multiome (RNA + ATAC)? → MultiVI (references/multiome_multivi.md)
└── scATAC-seq only? → PeakVI (references/atac_peakvi.md)

Have spatial data?
└── Need cell type deconvolution? → DestVI (references/spatial_deconvolution.md)

Have pre-trained reference model?
└── Map query to reference? → scArches (references/scarches_mapping.md)

Need RNA velocity?
└── veloVI (references/rna_velocity_velovi.md)

Strong cross-technology batch effects?
└── sysVI (references/batch_correction_sysvi.md)
```
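
The top-level questions are independent, so one project can need several models. A minimal sketch of the tree as a lookup, where the task names, `ROUTES`, and `recommend` are hypothetical (this is not `auto_select_model()`); the models and reference files come from the tree.

```python
# Hypothetical task names mapped to (model, reference file) from the tree
ROUTES = {
    "citeseq": ("totalVI", "citeseq_totalvi.md"),
    "multiome": ("MultiVI", "multiome_multivi.md"),
    "atac": ("PeakVI", "atac_peakvi.md"),
    "deconvolve": ("DestVI", "spatial_deconvolution.md"),
    "map_query": ("scArches", "scarches_mapping.md"),
    "velocity": ("veloVI", "rna_velocity_velovi.md"),
    "cross_technology": ("sysVI", "batch_correction_sysvi.md"),
}


def recommend(tasks, has_labels=False):
    """Hypothetical helper: return one (model, reference path) pair per task."""
    picks = []
    for task in tasks:
        if task == "integrate":
            # The only branch that depends on cell type labels
            model, ref = (
                ("scANVI", "label_transfer.md") if has_labels
                else ("scVI", "scrna_integration.md")
            )
        else:
            model, ref = ROUTES[task]  # Raises KeyError for an unknown task
        picks.append((model, f"references/{ref}"))
    return picks
```

For example, `recommend(["integrate", "velocity"], has_labels=True)` selects scANVI and veloVI.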

## Key Resources

- [scvi-tools Documentation](https://docs.scvi-tools.org/)
- [scvi-tools Tutorials](https://docs.scvi-tools.org/en/stable/tutorials/index.html)
- [Model Hub](https://huggingface.co/scvi-tools)
- [GitHub Issues](https://github.com/scverse/scvi-tools/issues)
