# scATAC-seq Analysis with PeakVI

This reference covers single-cell ATAC-seq analysis using PeakVI for dimensionality reduction, batch correction, and differential accessibility.

## Overview

PeakVI is a deep generative model for scATAC-seq data that:
- Models binary accessibility (peak open/closed)
- Handles batch effects
- Provides latent representation for clustering
- Enables differential accessibility analysis

## Prerequisites

```python
import scvi
import scanpy as sc
import numpy as np
import anndata as ad

# Report the installed scvi-tools version before starting the analysis
version_message = f"scvi-tools version: {scvi.__version__}"
print(version_message)
```

## Step 1: Load and Prepare ATAC Data

### From 10x Genomics (Cell Ranger ATAC)

```python
# Peak-cell matrix from fragments
# Usually in filtered_peak_bc_matrix format

adata = sc.read_10x_h5("filtered_peak_bc_matrix.h5")

# Or from mtx format
adata = sc.read_10x_mtx("filtered_peak_bc_matrix/")

# Check structure
print(f"Cells: {adata.n_obs}, Peaks: {adata.n_vars}")
print(f"Sparsity: {1 - adata.X.nnz / (adata.n_obs * adata.n_vars):.2%}")
```

### From ArchR/Signac

```python
# Export from ArchR (in R)
# saveArchRProject(proj, outputDirectory="atac_export", load=FALSE)
# Then read the exported files in Python

# From Signac:
# Export peak matrix and metadata
```

## Step 2: Quality Control

```python
# Compute QC metrics and store them on adata
sc.pp.calculate_qc_metrics(adata, inplace=True)

# Copy scanpy's gene-oriented columns to ATAC-friendly names:
# - n_genes_by_counts -> n_peaks (peaks per cell)
# - total_counts      -> total_fragments (fragments per cell)
for alias, metric in (
    ('n_peaks', 'n_genes_by_counts'),
    ('total_fragments', 'total_counts'),
):
    adata.obs[alias] = adata.obs[metric]

# Keep cells with more than 500 peaks; the upper bound removes potential doublets
peaks_per_cell = adata.obs['n_peaks']
keep_cells = (peaks_per_cell > 500) & (peaks_per_cell < 50000)
adata = adata[keep_cells].copy()

# Drop peaks accessible in fewer than 10 of the remaining cells
sc.pp.filter_genes(adata, min_cells=10)

print(f"After QC: {adata.shape}")
```

### Binarize Data

```python
# PeakVI works with binary accessibility: any positive count becomes 1.
# Data that is already 0/1 keeps its values.
is_accessible = adata.X > 0
adata.X = is_accessible.astype(np.float32)

# Sanity check on the stored values
check_message = f"Unique values: {np.unique(adata.X.data)}"
print(check_message)
```

## Step 3: Feature Selection

Feature (peak) selection is less established for ATAC-seq than gene selection is for RNA-seq. Options:

### Option A: Most Accessible Peaks

```python
# Column sums of the binarized matrix = number of cells in which each peak is open
peak_accessibility = np.asarray(adata.X.sum(axis=0)).ravel()

# argsort is ascending, so the 50k most accessible peaks are at the end
ranked_peaks = peak_accessibility.argsort()
top_peaks = ranked_peaks[-50000:]

adata = adata[:, top_peaks].copy()
```

### Option B: Variable Peaks

```python
# Keep only high-variance peaks, which are the most informative for clustering
from sklearn.feature_selection import VarianceThreshold

selector = VarianceThreshold(threshold=0.05).fit(adata.X)
variable_peaks = selector.get_support()  # Mask of peaks passing the threshold
adata = adata[:, variable_peaks].copy()
```

### Option C: Peaks Near Genes

```python
# Keep peaks within promoter regions or gene bodies
# Requires peak annotation
# gene_peaks = peaks with gene annotation
# adata = adata[:, adata.var['near_gene']].copy()
```

## Step 4: Add Batch Information

```python
# With multiple samples, copy the sample column (or another suitable one) to 'batch'
sample_column = 'sample_id'
adata.obs['batch'] = adata.obs[sample_column]

# Cells per batch
batch_sizes = adata.obs['batch'].value_counts()
print(batch_sizes)
```

## Step 5: Setup and Train PeakVI

```python
# Register the data; batch_key is optional and can be omitted for a single batch
scvi.model.PEAKVI.setup_anndata(adata, batch_key="batch")

# Architecture: 20 latent dimensions, two encoder and two decoder layers
model_params = dict(n_latent=20, n_layers_encoder=2, n_layers_decoder=2)
model = scvi.model.PEAKVI(adata, **model_params)

# Fit for at most 200 epochs, with early stopping enabled
train_params = dict(max_epochs=200, early_stopping=True, batch_size=128)
model.train(**train_params)

# Inspect the training ELBO curve
elbo_history = model.history['elbo_train']
elbo_history.plot()
```

## Step 6: Get Latent Representation

```python
# Store the PeakVI embedding for downstream analysis
latent_key = "X_PeakVI"
adata.obsm[latent_key] = model.get_latent_representation()

# Build the neighbor graph on the embedding, then run UMAP and Leiden
sc.pp.neighbors(adata, n_neighbors=15, use_rep=latent_key)
sc.tl.umap(adata)
sc.tl.leiden(adata, resolution=0.5)

# Plot clusters and batches side by side
umap_colors = ['leiden', 'batch']
sc.pl.umap(adata, color=umap_colors, ncols=2)
```

## Step 7: Differential Accessibility

```python
# Differential accessibility between clusters
da_results = model.differential_accessibility(
    groupby='leiden',
    group1='0',
    group2='1'
)

# Filter significant peaks
da_sig = da_results[
    (da_results['is_da_fdr_0.05']) &
    (abs(da_results['lfc_mean']) > 1)
]

print(f"Significant DA peaks: {len(da_sig)}")
print(da_sig.head())
```

### DA Between Conditions

```python
# Compare conditions within cell type
adata_subset = adata[adata.obs['cell_type'] == 'CD4 T cells'].copy()

da_condition = model.differential_accessibility(
    groupby='condition',
    group1='treated',
    group2='control'
)
```

## Step 8: Peak Annotation

```python
# Annotate peaks with nearest genes
# Using pybedtools or similar

# Example peak name format: chr1:1000-2000
# Parse into bed format for annotation

import pandas as pd

def parse_peak_names(peak_names):
    """Parse peak names into bed format."""
    records = []
    for peak in peak_names:
        chrom, coords = peak.split(':')
        start, end = coords.split('-')
        records.append({
            'chrom': chrom,
            'start': int(start),
            'end': int(end),
            'peak': peak
        })
    return pd.DataFrame(records)

# One row of coordinates per peak in adata
all_peaks = adata.var_names
peak_bed = parse_peak_names(peak_names=all_peaks)
```

## Step 9: Motif Analysis

```python
# Export significant peaks for motif analysis with HOMER, MEME, or chromVAR

# Select the coordinates of the significant peaks
sig_peaks = list(da_sig.index)
is_significant = peak_bed['peak'].isin(sig_peaks)
peak_bed_sig = peak_bed.loc[is_significant]

# Write as a tab-separated file with no header and no index column
peak_bed_sig.to_csv(
    "significant_peaks.bed",
    sep='\t',
    header=False,
    index=False
)

# Then run HOMER:
# findMotifsGenome.pl significant_peaks.bed hg38 motif_output/ -size 200
```

## Step 10: Gene Activity Scores

```python
# Compute gene activity from peak accessibility
# (Requires peak-gene annotations)

def compute_gene_activity(adata, peak_gene_map):
    """
    Compute gene activity scores from peak accessibility.
    
    The score of a gene in a cell is the sum of adata.X over all peaks
    mapped to that gene. Peaks absent from adata.var_names are ignored;
    genes with no matching peak get a score of zero.
    
    Parameters
    ----------
    adata : AnnData
        ATAC data with peaks
    peak_gene_map : dict
        Mapping of peaks to genes
        
    Returns
    -------
    AnnData with gene activity scores (cells x genes, sparse), with genes
    ordered by first appearance in peak_gene_map
    """
    from scipy.sparse import csr_matrix
    
    # dict.fromkeys deduplicates while keeping a reproducible order
    genes = list(dict.fromkeys(peak_gene_map.values()))
    gene_pos = {gene: j for j, gene in enumerate(genes)}
    
    # Peak name -> column index (first occurrence wins for duplicate names)
    peak_pos = {}
    for i, peak in enumerate(adata.var_names):
        peak_pos.setdefault(peak, i)
    
    rows, cols = [], []
    for peak, gene in peak_gene_map.items():
        if peak in peak_pos:
            rows.append(peak_pos[peak])
            cols.append(gene_pos[gene])
    
    # Peaks x genes indicator: one sparse product sums each gene's peaks
    # without allocating a dense cells x genes array.
    indicator = csr_matrix(
        (np.ones(len(rows)), (np.array(rows, dtype=int), np.array(cols, dtype=int))),
        shape=(adata.n_vars, len(genes))
    )
    gene_matrix = csr_matrix(adata.X) @ indicator
    
    adata_gene = ad.AnnData(
        X=csr_matrix(gene_matrix),
        obs=adata.obs.copy(),
        var=pd.DataFrame(index=genes)
    )
    
    return adata_gene
```

## Complete Pipeline

```python
def analyze_scatac(
    adata,
    batch_key=None,
    n_top_peaks=50000,
    n_latent=20,
    resolution=0.5,
    min_peaks_per_cell=500,
    max_peaks_per_cell=None,
    min_cells_per_peak=10,
    max_epochs=200
):
    """
    Complete scATAC-seq analysis with PeakVI.
    
    Works on a copy of the input: QC, binarization, peak selection,
    PeakVI training, then neighbors, UMAP and Leiden on the latent space.
    
    Parameters
    ----------
    adata : AnnData
        Raw peak-cell matrix
    batch_key : str, optional
        Batch annotation column
    n_top_peaks : int
        Number of top peaks to use
    n_latent : int
        Latent dimensions
    resolution : float
        Leiden clustering resolution
    min_peaks_per_cell : int
        Keep cells with more than this many accessible peaks
    max_peaks_per_cell : int, optional
        If given, keep cells with fewer than this many accessible peaks
        (e.g. 50000 to remove potential doublets)
    min_cells_per_peak : int
        Keep peaks accessible in at least this many cells
    max_epochs : int
        Maximum number of training epochs
        
    Returns
    -------
    Tuple of (processed AnnData, trained model)
    """
    import scvi
    import scanpy as sc
    import numpy as np
    
    adata = adata.copy()
    
    # QC (scanpy's n_genes_by_counts is the number of peaks per cell here)
    sc.pp.calculate_qc_metrics(adata, inplace=True)
    peaks_per_cell = adata.obs['n_genes_by_counts']
    keep_cells = peaks_per_cell > min_peaks_per_cell
    if max_peaks_per_cell is not None:
        keep_cells &= peaks_per_cell < max_peaks_per_cell
    adata = adata[keep_cells].copy()
    sc.pp.filter_genes(adata, min_cells=min_cells_per_peak)
    
    # Binarize
    adata.X = (adata.X > 0).astype(np.float32)
    
    # Select top peaks (argsort is ascending, so take from the end)
    if adata.n_vars > n_top_peaks:
        peak_accessibility = np.array(adata.X.sum(axis=0)).flatten()
        top_peaks = np.argsort(peak_accessibility)[-n_top_peaks:]
        adata = adata[:, top_peaks].copy()
    
    # Setup PeakVI
    scvi.model.PEAKVI.setup_anndata(adata, batch_key=batch_key)
    
    # Train
    model = scvi.model.PEAKVI(adata, n_latent=n_latent)
    model.train(max_epochs=max_epochs, early_stopping=True)
    
    # Latent representation
    adata.obsm["X_PeakVI"] = model.get_latent_representation()
    
    # Clustering
    sc.pp.neighbors(adata, use_rep="X_PeakVI")
    sc.tl.umap(adata)
    sc.tl.leiden(adata, resolution=resolution)
    
    return adata, model

# Usage: run the full pipeline, treating each sample as a batch
adata, model = analyze_scatac(adata, batch_key="sample", n_top_peaks=50000)

# UMAP colored by cluster and by sample
plot_keys = ['leiden', 'sample']
sc.pl.umap(adata, color=plot_keys)

# Differential accessibility: Leiden cluster 0 vs. cluster 1
comparison = dict(groupby='leiden', group1='0', group2='1')
da_results = model.differential_accessibility(**comparison)
```

## Integration with scRNA-seq

For multiome data, or separate RNA and ATAC measurements from the same cells:

```python
# See MultiVI for joint RNA+ATAC analysis
# Or use WNN (weighted nearest neighbors) approach

# Transfer labels from RNA to ATAC using shared latent space
```

## Troubleshooting

| Issue | Cause | Solution |
|-------|-------|----------|
| Training slow | Too many peaks | Subset to top 50k peaks |
| Poor clustering | Too few informative peaks | Use variable peaks |
| Batch dominates | Strong technical effects | Ensure batch_key is set |
| Memory error | Large peak matrix | Use sparse format, reduce peaks |

## Key References

- Ashuach et al. (2022) "PeakVI: A deep generative model for single-cell chromatin accessibility analysis"
