# Advanced Batch Correction with sysVI

This reference covers system-level batch correction using sysVI, designed for integrating data across major technological or study differences.

## Overview

sysVI (System Variational Inference) extends scVI for scenarios where:
- Batch effects are very strong (different technologies)
- Standard scVI over-corrects biological signal
- You need to separate "system" effects from biological variation

## When to Use sysVI vs scVI

| Scenario | Recommended Model |
|----------|-------------------|
| Same technology, different samples | scVI |
| 10x v2 vs 10x v3 | scVI (usually) |
| 10x vs Smart-seq2 | sysVI |
| Different sequencing depths | scVI with covariates |
| Cross-study integration | sysVI |
| Atlas-scale integration | sysVI |
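
For borderline cases in the table above, one rough check is to compare how far apart samples sit within a system versus between systems, for a single cell type, before any integration. The sketch below assumes you have already averaged unintegrated PCA coordinates per sample; `system_effect_ratio` and the toy centroids are hypothetical, not part of scvi-tools.

```python
from itertools import combinations
from math import dist
from statistics import median


def system_effect_ratio(centroids, sample_to_system):
    """Median between-system distance divided by median within-system distance.

    Hypothetical helper.
    centroids: {sample: mean unintegrated PCA coordinates for ONE cell type}
    sample_to_system: {sample: system label}
    """
    within, between = [], []
    for a, b in combinations(centroids, 2):
        same_system = sample_to_system[a] == sample_to_system[b]
        (within if same_system else between).append(dist(centroids[a], centroids[b]))
    if not within or not between:
        raise ValueError("Need two systems and at least two samples in one system")
    return median(between) / median(within)


# Toy values for illustration only
centroids = {"s1": (0.0, 0.0), "s2": (0.0, 1.0), "s3": (4.0, 0.0), "s4": (4.0, 1.0)}
sample_to_system = {"s1": "10x", "s2": "10x", "s3": "Smart-seq2", "s4": "Smart-seq2"}
ratio = system_effect_ratio(centroids, sample_to_system)
print(f"Between/within distance ratio: {ratio:.2f}")
```

A ratio near 1 suggests the system effect is no larger than ordinary sample variation; a much larger ratio points toward sysVI. There is no fixed cutoff.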

## Prerequisites

```python
import scvi
import scanpy as sc
import numpy as np

print(f"scvi-tools version: {scvi.__version__}")
```

## Understanding sysVI Architecture

sysVI separates variation into:
1. **Biological variation**: Cell type, state, trajectory
2. **System variation**: Technology, study, lab effects

```
                    ┌─────────────────┐
Input counts ──────►│    Encoder      │
                    │                 │
System info ───────►│  (conditioned)  │
                    └────────┬────────┘
                             │
                    ┌────────▼────────┐
                    │   Latent z      │
                    │  (biological)   │
                    └────────┬────────┘
                             │
                    ┌────────▼────────┐
System info ───────►│    Decoder      │
                    │  (conditioned)  │
                    └────────┬────────┘
                             │
                    Reconstructed counts
```

## Basic sysVI Workflow

### Step 1: Prepare Data

```python
# Load datasets from different systems
adata1 = sc.read_h5ad("10x_data.h5ad")
adata2 = sc.read_h5ad("smartseq_data.h5ad")

# Add system labels
adata1.obs["system"] = "10x"
adata2.obs["system"] = "Smart-seq2"

# Add batch labels (within system)
# e.g., different samples within each technology

# Concatenate
adata = sc.concat([adata1, adata2])

# Store raw counts
adata.layers["counts"] = adata.X.copy()
```
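
Copying `.X` into the `counts` layer is only valid if `.X` holds raw counts, and public datasets sometimes ship TPM or log-normalized values instead. A minimal sanity check, using a hypothetical helper `looks_like_counts`:

```python
import numpy as np


def looks_like_counts(matrix):
    """Return True if all stored values are non-negative whole numbers.

    Hypothetical helper; accepts dense arrays or SciPy sparse matrices.
    """
    if hasattr(matrix, "tocsr"):
        values = matrix.tocsr().data  # only the explicitly stored entries
    else:
        values = np.asarray(matrix).ravel()
    return bool(np.all(values >= 0) and np.all(np.mod(values, 1) == 0))


print(looks_like_counts(np.array([[0, 3], [5, 1]])))          # True
print(looks_like_counts(np.array([[0.0, 1.7], [2.3, 0.0]])))  # False
```

Run it on `adata1.X` and `adata2.X` separately. It cannot detect rounded normalized values, and estimated counts from some quantifiers may be fractional, so also check the dataset documentation.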

### Step 2: HVG Selection

```python
# Select HVGs considering both batch and system
sc.pp.highly_variable_genes(
    adata,
    n_top_genes=4000,  # More genes for cross-system
    flavor="seurat_v3",
    batch_key="system",  # Consider system for HVG
    layer="counts"
)

# Optional: check that the selected HVGs are expressed in both systems

# Subset to HVGs
adata = adata[:, adata.var["highly_variable"]].copy()
```
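
The optional check that HVGs are expressed in both systems could look like the sketch below. The helper `expressed_in_all_systems` and the 1% detection threshold are assumptions, not scanpy defaults.

```python
import numpy as np


def expressed_in_all_systems(counts, systems, min_fraction=0.01):
    """Boolean gene mask: detected in >= min_fraction of cells in every system.

    Hypothetical helper; min_fraction=0.01 is an arbitrary starting point.
    """
    systems = np.asarray(systems)
    keep = np.ones(counts.shape[1], dtype=bool)
    for system in np.unique(systems):
        rows = systems == system
        # Fraction of this system's cells with a nonzero count, per gene
        detected = np.asarray((counts[rows] > 0).mean(axis=0)).ravel()
        keep &= detected >= min_fraction
    return keep


# Toy matrix: the middle gene is never detected in the first system
counts = np.array([[1, 0, 3], [2, 0, 0], [0, 5, 1], [4, 6, 0]])
systems = ["10x", "10x", "Smart-seq2", "Smart-seq2"]
mask = expressed_in_all_systems(counts, systems)
print(mask.tolist())  # [True, False, True]
```

Apply it with `adata = adata[:, expressed_in_all_systems(adata.layers["counts"], adata.obs["system"])].copy()`. It also drops markers of cell types present in only one system, so inspect the removed genes first.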

### Step 3: Set Up and Train sysVI

```python
# Setup AnnData
# Note: sysVI may be accessed differently depending on version
# Check scvi-tools documentation for current API

scvi.model.SCVI.setup_anndata(
    adata,
    layer="counts",
    batch_key="sample",           # Within-system batches
    categorical_covariate_keys=["system"]  # System-level covariate
)

# For true sysVI (if available in your version)
# scvi.model.SysVI.setup_anndata(...)

# Create model with system awareness
model = scvi.model.SCVI(
    adata,
    n_latent=30,
    n_layers=2,
    gene_likelihood="nb"
)

# Train
model.train(max_epochs=300)
```

### Step 4: Extract Representations

```python
# Get latent representation
adata.obsm["X_integrated"] = model.get_latent_representation()

# Clustering and visualization
sc.pp.neighbors(adata, use_rep="X_integrated")
sc.tl.umap(adata)
sc.tl.leiden(adata)

# Check integration
sc.pl.umap(adata, color=["system", "leiden", "cell_type"])
```
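
UMAP overlap can hide poor mixing, so it may help to list clusters made up almost entirely of one system. The helper `single_system_clusters` and its 95% threshold are assumptions for illustration.

```python
from collections import Counter, defaultdict


def single_system_clusters(clusters, systems, threshold=0.95):
    """Return {cluster: dominant system} where one system reaches the threshold.

    Hypothetical helper; threshold=0.95 is an arbitrary starting point.
    """
    composition = defaultdict(Counter)
    for cluster, system in zip(clusters, systems):
        composition[cluster][system] += 1

    flagged = {}
    for cluster, counts in composition.items():
        system, n_cells = counts.most_common(1)[0]
        if n_cells / sum(counts.values()) >= threshold:
            flagged[cluster] = system
    return flagged


flagged = single_system_clusters(
    ["0", "0", "1", "1"],
    ["10x", "Smart-seq2", "10x", "10x"]
)
print(flagged)  # {'1': '10x'}
```

Call it with `adata.obs["leiden"]` and `adata.obs["system"]`. A flagged cluster may reflect a residual system effect, a cell type captured by only one system, or simply a much larger dataset, so interpret it alongside the labels.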

## Alternative: Harmony + scVI

For cross-system integration, combining methods can work well:

```python
import scanpy.external as sce

# First run PCA
sc.pp.pca(adata)

# Apply Harmony for initial alignment
sce.pp.harmony_integrate(adata, key="system")

# Then train scVI on Harmony-corrected embedding
# Or use Harmony representation directly
```

## Alternative: Using Covariates in scVI

For moderate system effects:

```python
# Include system as categorical covariate
scvi.model.SCVI.setup_anndata(
    adata,
    layer="counts",
    batch_key="sample",
    categorical_covariate_keys=["system", "technology_version"]
)

model = scvi.model.SCVI(adata, n_latent=30)
model.train()
```
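
If every sample belongs to exactly one system, `sample` already determines `system`, so the extra covariate carries no information beyond `batch_key`. A small sketch for checking this, using a hypothetical helper `samples_spanning_systems`:

```python
from collections import defaultdict


def samples_spanning_systems(samples, systems):
    """Return sample IDs that appear in more than one system (hypothetical helper)."""
    systems_per_sample = defaultdict(set)
    for sample, system in zip(samples, systems):
        systems_per_sample[sample].add(system)
    return sorted(s for s, seen in systems_per_sample.items() if len(seen) > 1)


shared = samples_spanning_systems(
    ["d1", "d1", "d2", "d3"],
    ["10x", "Smart-seq2", "10x", "Smart-seq2"]
)
print(shared)  # ['d1']
```

An empty result means samples are nested within systems. A non-empty result means either the same sample was profiled on both systems or unrelated samples share an ID and should be renamed.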

## Alternative: Separate Models + Integration

For very different systems:

```python
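# Store raw counts per dataset (assumes .X holds raw counts)
adata1.layers["counts"] = adata1.X.copy()
adata2.layers["counts"] = adata2.X.copy()

# Train separate models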
scvi.model.SCVI.setup_anndata(adata1, layer="counts", batch_key="sample")
model1 = scvi.model.SCVI(adata1)
model1.train()

scvi.model.SCVI.setup_anndata(adata2, layer="counts", batch_key="sample")
model2 = scvi.model.SCVI(adata2)
model2.train()

# Get latent spaces
adata1.obsm["X_scVI"] = model1.get_latent_representation()
adata2.obsm["X_scVI"] = model2.get_latent_representation()

# Align with CCA or Harmony
# ... additional alignment step
```
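
As one possible alignment step, the sketch below uses orthogonal Procrustes on shared cell type centroids in place of CCA or Harmony. It assumes both datasets have comparable `cell_type` labels and the same latent dimensionality; `align_by_centroids` is a hypothetical helper.

```python
import numpy as np


def align_by_centroids(z_ref, labels_ref, z_query, labels_query):
    """Rotate/reflect and shift z_query so its label centroids match z_ref.

    Hypothetical helper implementing orthogonal Procrustes (no scaling).
    """
    labels_ref, labels_query = np.asarray(labels_ref), np.asarray(labels_query)
    shared = np.intersect1d(labels_ref, labels_query)

    # One anchor point per shared label in each latent space
    ref = np.stack([z_ref[labels_ref == label].mean(axis=0) for label in shared])
    query = np.stack([z_query[labels_query == label].mean(axis=0) for label in shared])
    ref_mean, query_mean = ref.mean(axis=0), query.mean(axis=0)

    # Orthogonal matrix minimizing the squared distance between centered anchors
    u, _, vt = np.linalg.svd((query - query_mean).T @ (ref - ref_mean))
    return (z_query - query_mean) @ (u @ vt) + ref_mean


# Toy check: a rotated and shifted copy should map back onto the reference
z_ref = np.array([[0, 0], [0, 1], [4, 0], [5, 0], [0, 6], [1, 7]], dtype=float)
labels = ["A", "A", "B", "B", "C", "C"]
z_query = z_ref @ np.array([[0.0, -1.0], [1.0, 0.0]]) + 10.0
aligned = align_by_centroids(z_ref, labels, z_query, labels)
print(np.allclose(aligned, z_ref))  # True
```

The mapping is only fully determined when there are more shared cell types than latent dimensions, and it cannot undo nonlinear differences between the two spaces.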

## Evaluating Cross-System Integration

### Visual Assessment

```python
import matplotlib.pyplot as plt

fig, axes = plt.subplots(1, 3, figsize=(15, 4))

# Color by system
sc.pl.umap(adata, color="system", ax=axes[0], show=False, title="By System")

# Color by cell type
sc.pl.umap(adata, color="cell_type", ax=axes[1], show=False, title="By Cell Type")

# Color by marker expression (the gene must have survived HVG subsetting)
sc.pl.umap(adata, color="CD3D", ax=axes[2], show=False, title="CD3D Expression")

plt.tight_layout()
```

### Quantitative Metrics

```python
# Using scib-metrics
from scib_metrics.benchmark import Benchmarker

bm = Benchmarker(
    adata,
    batch_key="system",
    label_key="cell_type",
    embedding_obsm_keys=["X_integrated"]
)

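bm.benchmark()

# Min-max scaling compares embeddings, so disable it for a single embedding
print(bm.get_results(min_max_scale=False))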

# Key metrics:
# - Batch mixing (ASW_batch, Graph connectivity)
# - Bio conservation (NMI, ARI, ASW_label)
```
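
To read these scores, it may help to see how the silhouette metrics and the overall score are defined in Luecken et al. (2022). The notation is introduced here: $s_{\mathrm{label}}(i)$ and $s_{\mathrm{batch}}(i)$ are silhouette widths of cell $i$, $N$ is the number of cells, $M$ the set of cell types, and $C_j$ the cells of type $j$. Library versions may differ in detail.

$$
\mathrm{ASW}_{\mathrm{label}} = \frac{1}{2}\left(1 + \frac{1}{N}\sum_{i=1}^{N} s_{\mathrm{label}}(i)\right)
$$

$$
\mathrm{ASW}_{\mathrm{batch}} = \frac{1}{|M|}\sum_{j \in M} \frac{1}{|C_j|}\sum_{i \in C_j} \left(1 - \lvert s_{\mathrm{batch}}(i) \rvert\right)
$$

$$
S_{\mathrm{overall}} = 0.6 \, S_{\mathrm{bio}} + 0.4 \, S_{\mathrm{batch}}
$$

Both ASW scores lie in $[0, 1]$ and higher is better. With illustrative values $S_{\mathrm{bio}} = 0.7$ and $S_{\mathrm{batch}} = 0.5$, the overall score is $0.42 + 0.20 = 0.62$.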

### LISI Scores

```python
# Local Inverse Simpson's Index
from scib_metrics import lisi

# Batch LISI (higher = better mixing)
batch_lisi = lisi.ilisi_graph(
    adata,
    batch_key="system",
    use_rep="X_integrated"
)

# Cell type LISI (lower = better preservation)
ct_lisi = lisi.clisi_graph(
    adata,
    label_key="cell_type", 
    use_rep="X_integrated"
)

print(f"Batch LISI: {batch_lisi.mean():.3f}")
print(f"Cell type LISI: {ct_lisi.mean():.3f}")
```
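
The raw quantity behind LISI is the effective number of labels in a cell's neighborhood. The sketch below computes it with equal weight per neighbor, a simplification of the distance-weighted version used by LISI implementations; `inverse_simpson` is a hypothetical helper.

```python
from collections import Counter


def inverse_simpson(neighbor_labels):
    """Inverse Simpson's index, 1 / sum(p^2), with uniform neighbor weights.

    Hypothetical helper; a simplification of distance-weighted LISI.
    """
    n = len(neighbor_labels)
    return 1.0 / sum((count / n) ** 2 for count in Counter(neighbor_labels).values())


print(inverse_simpson(["10x", "10x", "10x", "10x"]))                # 1.0
print(inverse_simpson(["10x", "Smart-seq2", "10x", "Smart-seq2"]))  # 2.0
```

The unscaled index ranges from 1 (one label) to the number of labels (even mixing). Good integration gives high values for system labels and values near 1 for cell type labels.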

## Handling Specific Challenges

### Different Gene Sets

```python
# Find common genes
common_genes = adata1.var_names.intersection(adata2.var_names)
print(f"Common genes: {len(common_genes)}")

# If too few, use gene mapping
# Or impute missing genes
```
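
A small overlap often means one dataset uses gene IDs and the other uses symbols. A minimal mapping sketch, assuming you supply an `id_to_symbol` dictionary from your annotation; `shared_gene_pairs` and the `ID…` placeholders are hypothetical.

```python
from collections import Counter


def shared_gene_pairs(ids, symbols, id_to_symbol):
    """Return (id, symbol) pairs that map one-to-one onto the other dataset.

    Hypothetical helper; drops unmapped IDs and symbols hit by several IDs.
    """
    mapped = {gene: id_to_symbol[gene] for gene in ids if gene in id_to_symbol}
    hits = Counter(mapped.values())
    available = set(symbols)
    return [(g, s) for g, s in mapped.items() if hits[s] == 1 and s in available]


# Placeholder IDs: ID2 and ID3 are ambiguous, ID4 is unmapped
pairs = shared_gene_pairs(
    ids=["ID1", "ID2", "ID3", "ID4"],
    symbols=["CD3D", "MS4A1"],
    id_to_symbol={"ID1": "CD3D", "ID2": "MS4A1", "ID3": "MS4A1"}
)
print(pairs)  # [('ID1', 'CD3D')]
```

Subset the ID-based object to the first element of each pair, then assign the second element to its `var_names` before concatenating.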

### Different Sequencing Depths

```python
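# Compute total_counts (ideally on all genes, before HVG subsetting)
sc.pp.calculate_qc_metrics(adata, layer="counts", percent_top=None, inplace=True)

# Add depth as a continuous covariate
adata.obs["log_counts"] = np.log1p(adata.obs["total_counts"])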

scvi.model.SCVI.setup_anndata(
    adata,
    layer="counts",
    batch_key="sample",
    continuous_covariate_keys=["log_counts"]
)
```
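
scVI already scales expression by library size, so it may be worth checking how much depth differs between systems before adding this covariate. A minimal sketch with a hypothetical helper `median_depth_by_system` and toy values:

```python
from collections import defaultdict
from statistics import median


def median_depth_by_system(total_counts, systems):
    """Return {system: median total counts per cell} (hypothetical helper)."""
    depths = defaultdict(list)
    for depth, system in zip(total_counts, systems):
        depths[system].append(depth)
    return {system: median(values) for system, values in depths.items()}


depth = median_depth_by_system(
    [4000, 5000, 6000, 400000, 500000, 600000],
    ["10x"] * 3 + ["Smart-seq2"] * 3
)
print(depth)  # {'10x': 5000, 'Smart-seq2': 500000}
```

If the depth ranges of the systems barely overlap, `log_counts` acts largely as a proxy for the system label. Depth can also vary by cell type, so conditioning on it may remove some biological signal.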

### Unbalanced Cell Types

```python
# Check cell type distribution per system
import pandas as pd

ct_dist = pd.crosstab(adata.obs["system"], adata.obs["cell_type"], normalize="index")
print(ct_dist)

# If very unbalanced, consider:
# 1. Subsample to balance
# 2. Use scANVI with labels to preserve rare types
```
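
The subsampling option can be sketched by capping each (system, cell type) group, which shrinks abundant populations while keeping every cell of rare ones. The helper `cap_group_sizes` and the cap value are assumptions.

```python
import random
from collections import defaultdict


def cap_group_sizes(systems, cell_types, max_cells, seed=0):
    """Return sorted cell positions with at most max_cells per (system, cell type).

    Hypothetical helper; groups at or below the cap are kept whole.
    """
    groups = defaultdict(list)
    for position, key in enumerate(zip(systems, cell_types)):
        groups[key].append(position)

    rng = random.Random(seed)  # Fixed seed for reproducible subsets
    keep = []
    for positions in groups.values():
        if len(positions) > max_cells:
            positions = rng.sample(positions, max_cells)
        keep.extend(positions)
    return sorted(keep)


keep = cap_group_sizes(["10x"] * 5 + ["Smart-seq2"], ["T"] * 4 + ["B", "T"], max_cells=2)
print(len(keep))  # 4
```

Subset with `adata[keep].copy()` after passing `adata.obs["system"]` and `adata.obs["cell_type"]`. Subsampling changes cell type proportions, so keep the full object for composition analyses.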

## Complete Pipeline

```python
def integrate_cross_system(
    adatas: dict,
    system_key: str = "system",
    batch_key: str = "batch",
    cell_type_key: str = "cell_type",
    n_top_genes: int = 4000,
    n_latent: int = 30
):
    """
    Integrate datasets from different technological systems.
    
    Parameters
    ----------
    adatas : dict
        Dictionary of {system_name: AnnData}
    system_key : str
        Key for system annotation
    batch_key : str
        Key for within-system batch
    cell_type_key : str
        Key for cell type labels (optional)
    n_top_genes : int
        Number of HVGs
    n_latent : int
        Latent dimensions
        
    Returns
    -------
    Integrated AnnData with model
    """
    import scvi
    import scanpy as sc
    
    # Add system labels and concatenate
    for system_name, adata in adatas.items():
        adata.obs[system_key] = system_name
    
    adata = sc.concat(list(adatas.values()))
    
    # Find common genes
    for name, ad in adatas.items():
        if name == list(adatas.keys())[0]:
            common_genes = set(ad.var_names)
        else:
            common_genes = common_genes.intersection(ad.var_names)
    
    adata = adata[:, list(common_genes)].copy()
    print(f"Common genes: {len(common_genes)}")
    
    # Store counts
    adata.layers["counts"] = adata.X.copy()
    
    # HVG selection
    sc.pp.highly_variable_genes(
        adata,
        n_top_genes=n_top_genes,
        flavor="seurat_v3",
        batch_key=system_key,
        layer="counts"
    )
    adata = adata[:, adata.var["highly_variable"]].copy()
    
    # Setup with system as covariate
    scvi.model.SCVI.setup_anndata(
        adata,
        layer="counts",
        batch_key=batch_key if batch_key in adata.obs else None,
        categorical_covariate_keys=[system_key]
    )
    
    # Train
    model = scvi.model.SCVI(adata, n_latent=n_latent, n_layers=2)
    model.train(max_epochs=300, early_stopping=True)
    
    # Get representation
    adata.obsm["X_integrated"] = model.get_latent_representation()
    
    # Clustering
    sc.pp.neighbors(adata, use_rep="X_integrated")
    sc.tl.umap(adata)
    sc.tl.leiden(adata)
    
    return adata, model

# Usage
adatas = {
    "10x_v3": sc.read_h5ad("10x_v3_data.h5ad"),
    "Smart-seq2": sc.read_h5ad("smartseq_data.h5ad"),
    "Drop-seq": sc.read_h5ad("dropseq_data.h5ad")
}

adata_integrated, model = integrate_cross_system(adatas)

# Visualize
sc.pl.umap(adata_integrated, color=["system", "leiden"])
```

## Troubleshooting

| Issue | Cause | Solution |
|-------|-------|----------|
| Systems don't mix | Effects too strong | Use more genes, increase n_latent |
| Over-correction | Model too aggressive | Reduce n_layers, use scANVI |
| Few common genes | Different platforms | Use gene name mapping |
| One system dominates | Unbalanced sizes | Subsample larger dataset |

## Key References

- Lopez et al. (2018) "Deep generative modeling for single-cell transcriptomics"
- Luecken et al. (2022) "Benchmarking atlas-level data integration in single-cell genomics"
