# CITE-seq Analysis with totalVI

This reference covers multi-modal analysis of CITE-seq data (RNA + surface proteins) using totalVI.

## Overview

CITE-seq combines:
- scRNA-seq (transcriptome)
- Protein surface markers (antibody-derived tags, ADT)

totalVI jointly models both modalities to:
- Integrate across batches
- Denoise protein signal
- Learn joint latent representation
- Enable cross-modal imputation

## Prerequisites

```python
import scvi
import scanpy as sc
import mudata as md
import numpy as np
import pandas as pd

# Report the installed scvi-tools version
version_message = f"scvi-tools version: {scvi.__version__}"
print(version_message)
```

## Step 1: Load CITE-seq Data

### From 10x Genomics (Cell Ranger)

```python
# The h5 file holds both modalities; gex_only=False keeps the antibody features
adata_all = sc.read_10x_h5("filtered_feature_bc_matrix.h5", gex_only=False)

# Separate RNA and protein by feature type
feature_types = adata_all.var['feature_types']
adata_rna = adata_all[:, feature_types == 'Gene Expression'].copy()
adata_protein = adata_all[:, feature_types == 'Antibody Capture'].copy()

# De-duplicate names per modality (after splitting), so an antibody that shares
# its name with a gene is not renamed
adata_rna.var_names_make_unique()
adata_protein.var_names_make_unique()

print(f"RNA: {adata_rna.shape}")
print(f"Protein: {adata_protein.shape}")
```

### From MuData

```python
# Load a MuData file and copy out each modality
# (adjust the keys if your modalities are named differently)
mdata = md.read_h5mu("cite_seq.h5mu")

adata_rna, adata_protein = (
    mdata[modality].copy() for modality in ('rna', 'protein')
)
```

### Combine into Single AnnData

```python
# totalVI expects protein data in obsm
# Keep only cells present in both modalities, in the same order, so that each
# protein row belongs to the matching RNA cell
common_cells = adata_rna.obs_names.intersection(adata_protein.obs_names)
adata = adata_rna[common_cells].copy()
protein_matrix = adata_protein[common_cells].copy().X

# Add protein expression to obsm (densify if sparse)
adata.obsm["protein_expression"] = (
    protein_matrix.toarray() if hasattr(protein_matrix, 'toarray') else protein_matrix
)

# Store protein names (same order as the obsm columns)
adata.uns["protein_names"] = list(adata_protein.var_names)
```

## Step 2: Quality Control

### RNA QC

```python
# Standard RNA QC
# Handle both human (MT-) and mouse (mt-, Mt-) mitochondrial genes
adata.var['mt'] = (
    adata.var_names.str.startswith('MT-') |
    adata.var_names.str.startswith('mt-') |
    adata.var_names.str.startswith('Mt-')
)
sc.pp.calculate_qc_metrics(adata, qc_vars=['mt'], inplace=True)

# Filter cells: more than 200 detected genes and under 20% mitochondrial counts
keep_cells = (adata.obs['n_genes_by_counts'] > 200) & (adata.obs['pct_counts_mt'] < 20)
adata = adata[keep_cells].copy()

# Filter genes detected in fewer than 3 cells
sc.pp.filter_genes(adata, min_cells=3)
```

### Protein QC

```python
# Range of total protein counts per cell
protein_counts = adata.obsm["protein_expression"]
protein_names = adata.uns["protein_names"]
print(f"Protein counts per cell: min={protein_counts.sum(1).min():.0f}, max={protein_counts.sum(1).max():.0f}")

# Report mean counts of isotype/control antibodies, which should be low
control_keywords = ('isotype', 'control')
for i, name in enumerate(protein_names):
    lowered = name.lower()
    if not any(keyword in lowered for keyword in control_keywords):
        continue
    print(f"{name}: mean={protein_counts[:, i].mean():.1f}")
```

## Step 3: Data Preparation

### Store Raw Counts

```python
# Keep a copy of the raw RNA counts in a dedicated layer
raw_counts = adata.X.copy()
adata.layers["counts"] = raw_counts

# Protein values must also be raw ADT counts (NOT CLR-normalized).
# WARNING: Seurat's NormalizeData(normalization.method = "CLR") transforms counts,
# so when importing from Seurat export the ADT assay's raw counts instead.
```

### HVG Selection for RNA

```python
# HVG selection applies to RNA only; totalVI uses all proteins regardless

# Select per batch when a batch column is available
hvg_batch_key = None
if "batch" in adata.obs:
    hvg_batch_key = "batch"

sc.pp.highly_variable_genes(
    adata,
    layer="counts",
    flavor="seurat_v3",
    n_top_genes=4000,  # Use more for CITE-seq
    batch_key=hvg_batch_key,
)

# Keep only the selected genes
hvg_mask = adata.var["highly_variable"]
adata = adata[:, hvg_mask].copy()
```

## Step 4: Setup and Train totalVI

```python
# Setup AnnData for totalVI
scvi.model.TOTALVI.setup_anndata(
    adata,
    layer="counts",
    protein_expression_obsm_key="protein_expression",
    batch_key="batch"  # Optional
)

# Create model
model = scvi.model.TOTALVI(
    adata,
    n_latent=20,
    latent_distribution="normal"  # or "ln" for log-normal
)

# Train
model.train(
    max_epochs=200,
    early_stopping=True,
    batch_size=128
)

# Check training
model.history['elbo_train'].plot()
```

## Step 5: Get Latent Representation

```python
# Joint latent space
adata.obsm["X_totalVI"] = model.get_latent_representation()

# Clustering and visualization on the joint representation
sc.pp.neighbors(adata, use_rep="X_totalVI")
sc.tl.umap(adata)
sc.tl.leiden(adata, resolution=1.0)

# The batch column is optional, so only color by keys that exist
color_keys = [key for key in ('leiden', 'batch') if key in adata.obs]
sc.pl.umap(adata, color=color_keys)
```

## Step 6: Denoised Protein Expression

```python
# Get denoised protein values
# This removes background noise from protein measurements

_, protein_denoised = model.get_normalized_expression(
    return_mean=True,
    transform_batch="batch1"  # Optional: normalize to specific batch
)

# Add to adata
adata.obsm["protein_denoised"] = protein_denoised

# Visualize denoised proteins
protein_names = adata.uns["protein_names"]
for i, protein in enumerate(protein_names[:5]):
    adata.obs[f"denoised_{protein}"] = protein_denoised[:, i]

sc.pl.umap(adata, color=[f"denoised_{p}" for p in protein_names[:5]])
```

## Step 7: Normalized RNA Expression

```python
# The model returns an (RNA, protein) pair; keep the RNA part
normalized_pair = model.get_normalized_expression(return_mean=True)
rna_normalized = normalized_pair[0]

# Save it as a layer for plotting
adata.layers["totalVI_normalized"] = rna_normalized
```

## Step 8: Differential Expression

### RNA Differential Expression

```python
# DE between clusters
de_rna = model.differential_expression(
    groupby="leiden",
    group1="0",
    group2="1"
)

# Filter significant genes
de_sig = de_rna[
    (de_rna['is_de_fdr_0.05']) &
    (abs(de_rna['lfc_mean']) > 1)
]

print(f"Significant DE genes: {len(de_sig)}")
```

### Protein Differential Expression

```python
# Protein DE
de_protein = model.differential_expression(
    groupby="leiden",
    group1="0",
    group2="1",
    mode="protein"
)

print(de_protein.head(20))
```

## Step 9: Visualization

### Protein Expression on UMAP

```python
# Denoised protein on UMAP
import matplotlib.pyplot as plt

# Must match entries of adata.uns["protein_names"] exactly
proteins_to_plot = ["CD3", "CD4", "CD8", "CD19", "CD14"]

protein_names = list(adata.uns["protein_names"])
denoised = np.asarray(adata.obsm["protein_denoised"])

# squeeze=False keeps axes 2-D even when plotting a single protein
fig, axes = plt.subplots(
    1, len(proteins_to_plot), figsize=(4*len(proteins_to_plot), 4), squeeze=False
)
for ax, protein in zip(axes[0], proteins_to_plot):
    # sc.pl.umap colors by key, so expose the values as an obs column
    obs_key = f"denoised_{protein}"
    adata.obs[obs_key] = denoised[:, protein_names.index(protein)]
    sc.pl.umap(
        adata,
        color=obs_key,
        ax=ax,
        title=protein,
        show=False
    )
plt.tight_layout()
```

### Joint Heatmap

```python
# Heatmap of top genes and proteins per cluster
sc.pl.dotplot(
    adata,
    var_names=de_sig.index[:20].tolist(),
    groupby="leiden",
    layer="totalVI_normalized"
)
```

## Step 10: Cell Type Annotation

```python
# Use both RNA and protein markers for annotation

# RNA markers
rna_markers = {
    'T cells': ['CD3D', 'CD3E'],
    'CD4 T': ['CD4'],
    'CD8 T': ['CD8A', 'CD8B'],
    'B cells': ['CD19', 'MS4A1'],
    'Monocytes': ['CD14', 'LYZ']
}

# Check denoised protein expression
for i, protein in enumerate(adata.uns["protein_names"]):
    if any(m in protein for m in ['CD3', 'CD4', 'CD8', 'CD19', 'CD14']):
        print(f"{protein}: cluster means")
        for cluster in adata.obs['leiden'].unique():
            mask = adata.obs['leiden'] == cluster
            mean_expr = adata.obsm["protein_denoised"][mask, i].mean()
            print(f"  Cluster {cluster}: {mean_expr:.2f}")
```

## Complete Pipeline

```python
def analyze_citeseq(
    adata_rna,
    adata_protein,
    batch_key=None,
    n_top_genes=4000,
    n_latent=20,
    max_pct_mt=20,
    max_epochs=200
):
    """
    Complete CITE-seq analysis with totalVI.

    Parameters
    ----------
    adata_rna : AnnData
        RNA expression (raw counts)
    adata_protein : AnnData
        Protein expression (raw counts)
    batch_key : str, optional
        Batch column in obs
    n_top_genes : int
        Number of HVGs
    n_latent : int
        Latent dimensions
    max_pct_mt : float
        Cells with a mitochondrial percentage at or above this value are removed
    max_epochs : int
        Maximum number of training epochs

    Returns
    -------
    Tuple of (processed AnnData, trained model)

    Raises
    ------
    ValueError
        If the RNA and protein objects share no cells
    """
    import scvi
    import scanpy as sc

    # Ensure same cells, in the same order
    common_cells = adata_rna.obs_names.intersection(adata_protein.obs_names)
    if len(common_cells) == 0:
        raise ValueError("adata_rna and adata_protein have no cells in common")
    adata = adata_rna[common_cells].copy()
    adata_protein = adata_protein[common_cells].copy()

    # Add protein to obsm (densify if sparse)
    protein_matrix = adata_protein.X
    adata.obsm["protein_expression"] = (
        protein_matrix.toarray() if hasattr(protein_matrix, 'toarray') else protein_matrix
    )
    adata.uns["protein_names"] = list(adata_protein.var_names)

    # RNA QC
    # Handle both human (MT-) and mouse (mt-, Mt-) mitochondrial genes
    adata.var['mt'] = (
        adata.var_names.str.startswith('MT-') |
        adata.var_names.str.startswith('mt-') |
        adata.var_names.str.startswith('Mt-')
    )
    sc.pp.calculate_qc_metrics(adata, qc_vars=['mt'], inplace=True)
    adata = adata[adata.obs['pct_counts_mt'] < max_pct_mt].copy()
    sc.pp.filter_genes(adata, min_cells=3)

    # Store counts
    adata.layers["counts"] = adata.X.copy()

    # HVG selection
    sc.pp.highly_variable_genes(
        adata,
        n_top_genes=n_top_genes,
        flavor="seurat_v3",
        batch_key=batch_key,
        layer="counts"
    )
    adata = adata[:, adata.var["highly_variable"]].copy()

    # Setup totalVI; register protein names so model outputs are labeled by name
    scvi.model.TOTALVI.setup_anndata(
        adata,
        layer="counts",
        protein_expression_obsm_key="protein_expression",
        protein_names_uns_key="protein_names",
        batch_key=batch_key
    )

    # Train
    model = scvi.model.TOTALVI(adata, n_latent=n_latent)
    model.train(max_epochs=max_epochs, early_stopping=True)

    # Get representations (arrays, so columns can be indexed positionally)
    adata.obsm["X_totalVI"] = model.get_latent_representation()
    rna_norm, protein_denoised = model.get_normalized_expression(
        return_mean=True,
        return_numpy=True
    )
    adata.layers["totalVI_normalized"] = rna_norm
    adata.obsm["protein_denoised"] = protein_denoised

    # Clustering
    sc.pp.neighbors(adata, use_rep="X_totalVI")
    sc.tl.umap(adata)
    sc.tl.leiden(adata)

    return adata, model

# Example: run the pipeline with batch correction
adata, model = analyze_citeseq(
    adata_rna=adata_rna, adata_protein=adata_protein, batch_key="batch"
)

# Plot clusters and batches on the UMAP
umap_colors = ['leiden', 'batch']
sc.pl.umap(adata, color=umap_colors)
```

## Troubleshooting

| Issue | Cause | Solution |
|-------|-------|----------|
| Protein signal noisy | Background not removed | Use the denoised protein values returned by `get_normalized_expression` instead of raw ADT counts |
| Batch effects persist | Need batch_key | Ensure batch_key is specified |
| Memory error | Too many genes | Reduce n_top_genes |
| Poor protein clustering | Few proteins | Normal - totalVI uses RNA for structure |

## Key References

- Gayoso et al. (2021) "Joint probabilistic modeling of single-cell multi-omic data with totalVI"
