# Data Preparation for scvi-tools

This reference covers how to prepare AnnData objects for scvi-tools models.

## Overview

RNA models such as scVI fit count distributions (e.g., negative binomial) directly to the expression matrix, so the input format matters. Key requirements:
1. **Raw counts** (not normalized)
2. **Highly variable gene selection**
3. **Proper setup_anndata() call**

## Step 1: Load and Inspect Data

```python
import scanpy as sc
import scvi
import numpy as np

# Load data
adata = sc.read_h5ad("data.h5ad")

# Check what's in adata.X
print(f"Shape: {adata.shape}")
print(f"X dtype: {adata.X.dtype}")
print(f"X contains integers: {np.allclose(adata.X.data, adata.X.data.astype(int))}")
print(f"X min: {adata.X.min()}, max: {adata.X.max()}")
```

### Verify Raw Counts

```python
# scvi-tools needs INTEGER counts
# If X appears normalized, check for raw counts

if hasattr(adata, 'raw') and adata.raw is not None:
    print("Found adata.raw")
    # Use raw counts
    adata = adata.raw.to_adata()
    
# Or check layers
if 'counts' in adata.layers:
    print("Found counts layer")
    # Will specify layer in setup_anndata
```
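
Because counts can live in `X`, a layer, or `.raw`, it can help to apply one test to every candidate. A minimal sketch follows; `looks_like_counts` and `find_count_source` are hypothetical helpers (not part of scanpy or scvi-tools), and the toy matrix is illustrative. The test is a heuristic: it assumes counts are finite, non-negative whole numbers.

```python
import numpy as np


def looks_like_counts(X):
    """Hypothetical helper: True if X holds finite, non-negative whole numbers."""
    # CSR/CSC matrices expose .nnz and store their values in .data
    values = X.data if hasattr(X, "nnz") else np.asarray(X)
    if values.size == 0:
        return False
    return bool(
        np.isfinite(values).all()
        and (values >= 0).all()
        and np.allclose(values, np.round(values))
    )


def find_count_source(candidates):
    """Hypothetical helper: name of the first candidate that looks like counts."""
    for name, matrix in candidates.items():
        if matrix is not None and looks_like_counts(matrix):
            return name
    return None


# Toy data: X is log-transformed, the layer still holds counts
counts = np.array([[0.0, 3.0, 1.0], [5.0, 0.0, 2.0]])
source = find_count_source({"X": np.log1p(counts), "layers/counts": counts})
print(source)  # layers/counts
```

The dtype alone is not informative: raw counts are often stored as floats, so the check looks at the values instead.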

## Step 2: Basic Filtering

```python
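# These steps read adata.X, so it should hold raw counts at this point
# Filter cells (common starting thresholds; tune per dataset)
sc.pp.filter_cells(adata, min_genes=200)
sc.pp.filter_cells(adata, max_genes=5000)

# Calculate the mitochondrial percentage per cell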
# Handle both human (MT-) and mouse (mt-, Mt-) mitochondrial genes
adata.var['mt'] = (
    adata.var_names.str.startswith('MT-') |
    adata.var_names.str.startswith('mt-') |
    adata.var_names.str.startswith('Mt-')
)
sc.pp.calculate_qc_metrics(adata, qc_vars=['mt'], inplace=True)
adata = adata[adata.obs['pct_counts_mt'] < 20].copy()

# Filter genes
sc.pp.filter_genes(adata, min_cells=3)

print(f"After filtering: {adata.shape}")
```
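
To make the mitochondrial filter concrete, here is a minimal NumPy sketch of the quantity behind `pct_counts_mt`: mitochondrial counts as a percentage of each cell's total counts. The gene list and counts are made-up toy values, and this illustrates the arithmetic rather than scanpy's implementation.

```python
import numpy as np

# Toy data (assumed): 2 cells x 4 genes
genes = ["MT-CO1", "mt-Nd1", "ACTB", "MTOR"]
counts = np.array([[1, 0, 8, 1],
                   [5, 5, 5, 5]])

# The hyphen matters: "MTOR" starts with "MT" but is not mitochondrial
is_mt = np.array([g.startswith(("MT-", "mt-", "Mt-")) for g in genes])

# Percentage of each cell's counts that come from mitochondrial genes
pct_mt = 100 * counts[:, is_mt].sum(axis=1) / counts.sum(axis=1)
keep = pct_mt < 20

print(pct_mt.tolist())  # [10.0, 50.0]
print(keep.tolist())    # [True, False]
```

If `var_names` holds Ensembl IDs rather than gene symbols, no name matches these prefixes and the filter removes nothing.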

## Step 3: Store Raw Counts

**Critical**: Always preserve raw counts before any normalization.

```python
# Store raw counts in a layer, without overwriting an existing counts layer
if "counts" not in adata.layers:
    adata.layers["counts"] = adata.X.copy()

# adata.X can now be normalized for other purposes (e.g., HVG selection)
# scvi-tools will read the counts layer
```
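
The `.copy()` call is what protects the counts. This small sketch uses a plain NumPy array as a stand-in for `adata.X` (the variable names and values are illustrative) to show how an in-place normalization changes an alias but not a copy.

```python
import numpy as np

X = np.array([[1.0, 3.0], [2.0, 2.0]])  # stand-in for adata.X

alias = X          # same underlying buffer as X
backup = X.copy()  # independent buffer

# In-place normalization: each row now sums to 1
X /= X.sum(axis=1, keepdims=True)

print(alias.tolist())   # [[0.25, 0.75], [0.5, 0.5]]
print(backup.tolist())  # [[1.0, 3.0], [2.0, 2.0]]
```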

## Step 4: Highly Variable Gene Selection

scvi-tools models typically work best with 1,500-5,000 highly variable genes (HVGs).

### For Single-Batch Data

```python
# Normalize a copy for HVG selection only, starting from the raw counts
adata_hvg = adata.copy()
adata_hvg.X = adata_hvg.layers["counts"].copy()
sc.pp.normalize_total(adata_hvg, target_sum=1e4)
sc.pp.log1p(adata_hvg)

# Select HVGs
sc.pp.highly_variable_genes(
    adata_hvg,
    n_top_genes=2000,
    flavor="seurat"  # or "cell_ranger"
)

# Transfer HVG annotation
adata.var['highly_variable'] = adata_hvg.var['highly_variable']
```
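
As a sketch of what the two normalization calls compute together, let $x_{cg}$ be the raw count of gene $g$ in cell $c$ (the symbols are introduced here for illustration). With `target_sum=1e4` and default options otherwise:

$$
\tilde{x}_{cg} = \ln\left(1 + 10^4 \cdot \frac{x_{cg}}{\sum_{g'} x_{cg'}}\right)
$$

For example, a gene with 2 counts in a cell with 5,000 total counts becomes $\ln(1 + 4) \approx 1.61$. The result is no longer an integer, which is why these values are used only for HVG selection and never passed to the model.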

### For Multi-Batch Data (Recommended)

```python
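# Use seurat_v3 flavor with batch_key (requires the scikit-misc package)
# Genes are ranked within each batch and the rankings are then combined,
# which avoids picking genes that vary only because of batch effects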
sc.pp.highly_variable_genes(
    adata,
    n_top_genes=2000,
    flavor="seurat_v3",
    batch_key="batch",  # Your batch column
    layer="counts"      # Use raw counts
)
```
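
The effect of `batch_key` can be seen in a simplified sketch. It swaps in a plain variance-to-mean ratio for the `seurat_v3` statistic and combines batches by median rank; the helper names and toy matrix are hypothetical, and this is not scanpy's implementation.

```python
import numpy as np


def dispersion(X):
    """Simplified per-gene score (variance / mean), not the seurat_v3 statistic."""
    mean = X.mean(axis=0)
    return X.var(axis=0) / np.where(mean > 0, mean, 1.0)


def rank_desc(scores):
    """Rank 0 goes to the highest score."""
    return np.argsort(np.argsort(-scores, kind="stable"), kind="stable")


def batch_aware_top(X, batch, n_top):
    """Hypothetical helper: rank genes per batch, then sort by median rank."""
    ranks = [rank_desc(dispersion(X[batch == b])) for b in np.unique(batch)]
    return np.argsort(np.median(ranks, axis=0), kind="stable")[:n_top]


# Gene 0 differs only between batches; gene 1 varies within each batch
X = np.array([[1.0, 2.0, 5.0],
              [1.0, 8.0, 5.0],
              [20.0, 2.0, 5.0],
              [20.0, 8.0, 5.0]])
batch = np.array(["a", "a", "b", "b"])

pooled_top = int(np.argmax(dispersion(X)))
batch_top = batch_aware_top(X, batch, n_top=1).tolist()
print(pooled_top)  # 0
print(batch_top)   # [1]
```

Pooling all cells favors the batch-driven gene, while ranking within batches favors the gene that varies among cells in every batch.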

### Subset to HVGs

```python
# Subset to highly variable genes
adata = adata[:, adata.var['highly_variable']].copy()
print(f"After HVG selection: {adata.shape}")
```

## Step 5: Setup AnnData

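The `setup_anndata()` class method records which layer and `adata.obs` columns the model will read. Call it after all filtering and subsetting, on the same object you pass to the model.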

### Basic Setup

```python
scvi.model.SCVI.setup_anndata(
    adata,
    layer="counts"  # Specify layer with raw counts
)
```

### With Batch Information

```python
scvi.model.SCVI.setup_anndata(
    adata,
    layer="counts",
    batch_key="batch"  # Column in adata.obs
)
```

### With Cell Type Labels (for scANVI)

```python
scvi.model.SCANVI.setup_anndata(
    adata,
    layer="counts",
    batch_key="batch",
    labels_key="cell_type"  # Column with cell type labels
)
```
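
scANVI identifies unlabeled cells by a placeholder value, so missing annotations need to be replaced with one before setup. A minimal sketch, assuming missing labels are stored as NaN and `"Unknown"` is the placeholder; `fill_unlabeled` is a hypothetical helper.

```python
import pandas as pd


def fill_unlabeled(labels, unlabeled="Unknown"):
    """Hypothetical helper: replace missing labels with a placeholder category."""
    labels = labels.astype("category")
    # fillna on a categorical fails unless the value is already a category
    if unlabeled not in labels.cat.categories:
        labels = labels.cat.add_categories([unlabeled])
    return labels.fillna(unlabeled)


# Toy stand-in for adata.obs["cell_type"]
cell_type = pd.Series(["T cell", None, "B cell"], dtype="category")
filled = fill_unlabeled(cell_type)
print(filled.tolist())  # ['T cell', 'Unknown', 'B cell']
```

Assign the result back to `adata.obs["cell_type"]` and pass the same string as `unlabeled_category` to `SCANVI.setup_anndata()`.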

### With Continuous Covariates

```python
scvi.model.SCVI.setup_anndata(
    adata,
    layer="counts",
    batch_key="batch",
    continuous_covariate_keys=["percent_mito", "n_genes"]
)
```

### With Categorical Covariates

```python
scvi.model.SCVI.setup_anndata(
    adata,
    layer="counts",
    batch_key="batch",
    categorical_covariate_keys=["donor", "technology"]
)
```
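
Every batch, label, and covariate key must name an existing `adata.obs` column. One way to catch typos before setup is sketched here; `missing_obs_keys` is a hypothetical helper and the column names are made up.

```python
from difflib import get_close_matches


def missing_obs_keys(columns, requested):
    """Hypothetical helper: map each missing key to its closest column name, if any."""
    columns = list(columns)
    return {
        key: get_close_matches(key, columns, n=1)
        for key in requested
        if key not in columns
    }


# Toy stand-in for adata.obs.columns
obs_columns = ["batch", "donor_id", "technology"]
problems = missing_obs_keys(obs_columns, ["batch", "donor", "technology"])
print(problems)  # {'donor': ['donor_id']}
```

On real data, pass `adata.obs.columns` as the first argument; an empty result means all keys exist.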

## Multi-Modal Data Setup

### CITE-seq (for totalVI)

```python
# Protein data in adata.obsm
# RNA in adata.X, protein in separate matrix

# Add protein data
adata.obsm["protein_expression"] = protein_counts  # numpy array

# Setup for totalVI
scvi.model.TOTALVI.setup_anndata(
    adata,
    layer="counts",
    batch_key="batch",
    protein_expression_obsm_key="protein_expression"
)
```
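
A plain array carries no barcodes, so a protein matrix loaded separately can fall out of step with `adata` after cell filtering. A minimal sketch of aligning it by barcode, assuming the protein barcodes are available as a list; `align_protein_rows` and the toy values are hypothetical.

```python
import numpy as np


def align_protein_rows(protein, protein_barcodes, cell_barcodes):
    """Hypothetical helper: reorder protein rows to match cell_barcodes."""
    row_of = {bc: i for i, bc in enumerate(protein_barcodes)}
    missing = [bc for bc in cell_barcodes if bc not in row_of]
    if missing:
        raise KeyError(f"{len(missing)} cells have no protein measurement")
    return protein[[row_of[bc] for bc in cell_barcodes]]


# Toy data: three cells measured, two kept after RNA QC
protein = np.array([[1, 2], [3, 4], [5, 6]])
aligned = align_protein_rows(protein, ["c1", "c2", "c3"], ["c3", "c1"])
print(aligned.tolist())  # [[5, 6], [1, 2]]
```

On real data, pass `adata.obs_names` as `cell_barcodes` and store the result in `adata.obsm["protein_expression"]`.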

### Multiome RNA+ATAC (for MultiVI)

```python
# RNA and ATAC in separate AnnData objects or MuData

import mudata as md

# If using MuData
mdata = md.read("multiome.h5mu")

scvi.model.MULTIVI.setup_mudata(
    mdata,
    rna_layer="counts",
    protein_layer=None,
    batch_key="batch",
    modalities={"rna": "rna", "accessibility": "atac"}
)
```

## Complete Preparation Pipeline

For a complete preparation function, use `prepare_adata()` from `scripts/model_utils.py`:

```python
from model_utils import prepare_adata

# Prepare data with QC, HVG selection, and layer setup
adata = prepare_adata(
    adata,
    batch_key="batch",
    n_top_genes=2000,
    min_genes=200,
    max_mito_pct=20
)

# Then setup for your model
import scvi
scvi.model.SCVI.setup_anndata(adata, layer="counts", batch_key="batch")
```

This function handles:
- Mitochondrial QC filtering
- Cell and gene filtering
- Storing counts in layer
- HVG selection (batch-aware if batch_key provided)
- Subsetting to HVGs

## Checking Setup

```python
# View registered data
print(adata.uns['_scvi_manager_uuid'])
print(adata.uns['_scvi_adata_minify_type'])

# For scVI
scvi.model.SCVI.view_anndata_setup(adata)
```

## Common Issues and Solutions

| Issue | Cause | Solution |
|-------|-------|----------|
| "X should contain integers" | Normalized data in X | Use layer="counts" |
| "batch_key not found" | Wrong column name | Check adata.obs.columns |
| Sparse matrix errors | Incompatible format | Convert: adata.X = adata.X.toarray() |
| Memory error | Too many genes | Subset to HVGs first |
| NaN in data | Missing values | Filter or impute |
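
For the NaN case, a minimal sketch of the filtering option follows. It relies on NaN propagating through a row sum; `rows_with_nan` is a hypothetical helper and the matrix is toy data.

```python
import numpy as np


def rows_with_nan(X):
    """Hypothetical helper: boolean mask of cells with at least one NaN."""
    # Sparse .sum(axis=1) can return a 2-D matrix, so flatten it to 1-D
    row_sums = np.asarray(X.sum(axis=1)).ravel()
    return np.isnan(row_sums)


X = np.array([[1.0, 2.0], [np.nan, 0.0], [0.0, 4.0]])
bad = rows_with_nan(X)
print(bad.tolist())      # [False, True, False]
print(X[~bad].tolist())  # [[1.0, 2.0], [0.0, 4.0]]
```

On real data, compute the mask from `adata.layers["counts"]` and subset with `adata = adata[~bad].copy()` before calling `setup_anndata()`.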

## Data Format Reference

### Required

- `adata.X` or `adata.layers["counts"]`: Raw integer counts (sparse OK)
- `adata.obs`: Cell metadata DataFrame
- `adata.var`: Gene metadata DataFrame

### Recommended

- `adata.obs["batch"]`: Batch/sample identifiers
- `adata.var["highly_variable"]`: HVG boolean mask

### For scANVI

- `adata.obs["labels"]`: Cell type annotations
- Can include "Unknown" for unlabeled cells
