# Environment Setup for scvi-tools

This reference covers installation and environment configuration for scvi-tools.

## Installation Options

### Option 1: Conda Environment (Recommended)

```bash
# Create environment with GPU support
conda create -n scvi-env python=3.10
conda activate scvi-env

# Install scvi-tools
pip install scvi-tools

# For GPU acceleration (recommended for large datasets)
pip install torch --index-url https://download.pytorch.org/whl/cu118

# Common dependencies
pip install scanpy leidenalg
```

### Option 2: Pip Only

```bash
# Create virtual environment
python -m venv scvi-env
source scvi-env/bin/activate  # Linux/Mac
# scvi-env\Scripts\activate   # Windows

# Install
pip install scvi-tools scanpy
```

### Option 3: With Spatial Analysis Support

```bash
conda create -n scvi-spatial python=3.10
conda activate scvi-spatial

pip install scvi-tools scanpy squidpy
```

### Option 4: With MuData Support (Multiome)

```bash
pip install scvi-tools mudata muon
```

## Verify Installation

```python
import scvi
import torch
import scanpy as sc

print(f"scvi-tools version: {scvi.__version__}")
print(f"scanpy version: {sc.__version__}")
print(f"PyTorch version: {torch.__version__}")
print(f"GPU available: {torch.cuda.is_available()}")

if torch.cuda.is_available():
    print(f"GPU device: {torch.cuda.get_device_name(0)}")
    print(f"GPU memory: {torch.cuda.get_device_properties(0).total_memory / 1e9:.1f} GB")
```

## GPU Configuration

### Check CUDA Version

```bash
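# Highest CUDA version the installed NVIDIA driver supports
nvidia-smi

# Version of the local CUDA toolkit (only present if the toolkit is installed)
nvcc --version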
```
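
To read the driver's CUDA version from a script, a minimal sketch follows. It assumes `nvidia-smi` prints a `CUDA Version: X.Y` banner; `parse_driver_cuda` and `driver_cuda_version` are hypothetical helper names.

```python
import re
import shutil
import subprocess


def parse_driver_cuda(smi_output):
    """Hypothetical helper: return (major, minor) from nvidia-smi text, or None."""
    # Assumption: the output contains a banner like "CUDA Version: 12.2"
    match = re.search(r"CUDA Version:\s*(\d+)\.(\d+)", smi_output)
    return (int(match.group(1)), int(match.group(2))) if match else None


def driver_cuda_version():
    """Hypothetical helper: run nvidia-smi if it is on PATH and parse its output."""
    if shutil.which("nvidia-smi") is None:
        return None  # No NVIDIA driver tools found
    result = subprocess.run(["nvidia-smi"], capture_output=True, text=True)
    return parse_driver_cuda(result.stdout)


print(f"Driver CUDA version: {driver_cuda_version()}")
```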

### PyTorch CUDA Versions

| CUDA Version | PyTorch Install Command |
|--------------|------------------------|
| CUDA 11.8 | `pip install torch --index-url https://download.pytorch.org/whl/cu118` |
| CUDA 12.1 | `pip install torch --index-url https://download.pytorch.org/whl/cu121` |
| CPU only | `pip install torch --index-url https://download.pytorch.org/whl/cpu` |
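
The table can be turned into a lookup. This is a minimal sketch, assuming the conservative rule of picking the newest listed wheel that does not exceed the CUDA version reported by the driver; `torch_install_command` is a hypothetical helper and covers only the rows above.

```python
BASE_URL = "https://download.pytorch.org/whl"
# Only the CUDA builds listed in the table; add entries as needed
CUDA_WHEELS = {(11, 8): "cu118", (12, 1): "cu121"}


def torch_install_command(driver_cuda):
    """Hypothetical helper: driver_cuda is (major, minor), or None without a GPU."""
    # Assumption: a wheel is usable if its CUDA version <= the driver's version
    usable = [v for v in CUDA_WHEELS if driver_cuda is not None and v <= driver_cuda]
    tag = CUDA_WHEELS[max(usable)] if usable else "cpu"
    return f"pip install torch --index-url {BASE_URL}/{tag}"


print(torch_install_command((12, 2)))
# pip install torch --index-url https://download.pytorch.org/whl/cu121
```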

### Memory Management

```python
import torch

# Clear GPU cache between models
torch.cuda.empty_cache()

# Monitor memory usage
print(f"Allocated: {torch.cuda.memory_allocated() / 1e9:.2f} GB")
print(f"Cached: {torch.cuda.memory_reserved() / 1e9:.2f} GB")
```
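
A model's memory becomes releasable only after every reference to it is gone. A minimal sketch of the full cleanup order, where `release_gpu_memory` is a hypothetical helper and `model` is a placeholder object:

```python
import gc
import importlib.util


def release_gpu_memory():
    """Hypothetical helper: return True if the CUDA cache was emptied."""
    gc.collect()  # Collect unreachable objects, including reference cycles
    if importlib.util.find_spec("torch") is None:
        return False  # PyTorch is not installed
    import torch

    if not torch.cuda.is_available():
        return False  # Nothing to release on CPU-only setups
    torch.cuda.empty_cache()
    return True


model = object()  # Placeholder for a trained scvi-tools model
del model  # Drop the reference first, then release the cache
print(f"CUDA cache emptied: {release_gpu_memory()}")
```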

## Common Issues

| Issue | Cause | Solution |
|-------|-------|----------|
| `CUDA out of memory` | GPU memory exhausted | Reduce batch_size, use smaller model |
| `No GPU detected` | CUDA not installed | Install CUDA toolkit matching PyTorch |
| `Version mismatch` | PyTorch/CUDA incompatibility | Reinstall PyTorch with correct CUDA version |
| `Import error scvi` | Missing dependencies | `pip install scvi-tools[all]` |
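
The out-of-memory fix can be automated by halving the batch size and retrying. A minimal sketch, assuming the error surfaces as a `RuntimeError` whose message contains "out of memory"; `train_with_backoff` and `fake_train` are hypothetical names.

```python
def train_with_backoff(train_fn, batch_size=128, min_batch_size=16):
    """Hypothetical helper: return the batch size that trained successfully."""
    while batch_size >= min_batch_size:
        try:
            train_fn(batch_size)
            return batch_size
        except RuntimeError as err:
            # Assumption: OOM errors mention "out of memory"; re-raise anything else
            if "out of memory" not in str(err).lower():
                raise
            batch_size //= 2
    raise RuntimeError(f"Out of memory even near batch_size={min_batch_size}")


def fake_train(batch_size):
    """Hypothetical stand-in for training that only fits batches of 32 or fewer."""
    if batch_size > 32:
        raise RuntimeError("CUDA out of memory")


print(train_with_backoff(fake_train))  # 32
```

With a real model, pass a callable that builds a fresh model and calls `model.train(batch_size=batch_size)`, so each retry starts from a clean state.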

## Jupyter Setup

```bash
# Install Jupyter kernel
pip install ipykernel
python -m ipykernel install --user --name scvi-env --display-name "scvi-tools"

# For plotting in notebooks
pip install matplotlib seaborn
```
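
To confirm a notebook is running on the intended kernel, compare the interpreter prefix with the environment name. A minimal sketch, assuming the environment directory is named `scvi-env`; `running_in_env` is a hypothetical helper.

```python
import sys
from pathlib import Path


def running_in_env(name, prefix=None):
    """Hypothetical helper: check the last path component of the interpreter prefix."""
    # Assumption: the conda env or venv directory is named after the environment
    return Path(prefix or sys.prefix).name == name


print(f"Interpreter: {sys.executable}")
print(f"In scvi-env: {running_in_env('scvi-env')}")
```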

## Recommended Package Versions

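Set minimum versions as shown here; for full reproducibility, pin exact versions with `==`. Quote each specifier so the shell does not treat `>` as output redirection:

```bash
pip install \
    "scvi-tools>=1.0.0" \
    "scanpy>=1.9.0" \
    "anndata>=0.9.0" \
    "torch>=2.0.0"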
```
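
Once an environment works, its exact versions can be recorded for reuse. A minimal sketch using the standard library; `exact_pins` is a hypothetical helper and records only the packages you name, not their transitive dependencies.

```python
import sys
from importlib.metadata import PackageNotFoundError, version


def exact_pins(packages):
    """Hypothetical helper: return 'name==version' for each installed package."""
    pins = []
    for name in packages:
        try:
            pins.append(f"{name}=={version(name)}")
        except PackageNotFoundError:
            # Report missing packages on stderr so stdout stays a clean pin list
            print(f"not installed: {name}", file=sys.stderr)
    return pins


print("\n".join(exact_pins(["scvi-tools", "scanpy", "anndata", "torch"])))
```

A CUDA build of PyTorch may report a suffix such as `+cu118`; reinstalling that pin needs the matching PyTorch index URL. Use `pip freeze` to capture the whole environment.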

## Version Compatibility Guide

### scvi-tools 1.x vs 0.x API Changes

The 1.x release introduced breaking changes. Key differences:

| Operation | 0.x API (deprecated) | 1.x API (current) |
|-----------|---------------------|-------------------|
| Setup data | `scvi.data.setup_anndata(adata, ...)` | `scvi.model.SCVI.setup_anndata(adata, ...)` |
| Register data | `scvi.data.register_tensor_from_anndata(...)` | Built into `setup_anndata` |
| View setup | `scvi.data.view_anndata_setup(adata)` | `scvi.model.SCVI.view_anndata_setup(adata)` |

### Migration from 0.x to 1.x

```python
# OLD (0.x) - DEPRECATED
import scvi
scvi.data.setup_anndata(adata, layer="counts", batch_key="batch")
model = scvi.model.SCVI(adata)

# NEW (1.x) - CURRENT
import scvi
scvi.model.SCVI.setup_anndata(adata, layer="counts", batch_key="batch")
model = scvi.model.SCVI(adata)
```
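
When migrating existing scripts, a text scan can locate the old calls. A minimal sketch, assuming the calls are written with the full `scvi.data.` prefix (aliased imports are missed); `find_old_calls` is a hypothetical helper.

```python
import re

# The old scvi.data functions listed in the API changes table
OLD_FUNCTIONS = ("setup_anndata", "register_tensor_from_anndata", "view_anndata_setup")
PATTERN = re.compile(r"scvi\.data\.(" + "|".join(OLD_FUNCTIONS) + r")\b")


def find_old_calls(source):
    """Hypothetical helper: return (line_number, function_name) for each match."""
    # Assumption: calls use the full "scvi.data." prefix
    return [
        (lineno, match.group(1))
        for lineno, line in enumerate(source.splitlines(), start=1)
        for match in PATTERN.finditer(line)
    ]


example = 'import scvi\nscvi.data.setup_anndata(adata, layer="counts")\n'
print(find_old_calls(example))  # [(2, 'setup_anndata')]
```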

### Model-Specific Setup (1.x)

Each model has its own setup method:

```python
# scVI
scvi.model.SCVI.setup_anndata(adata, layer="counts", batch_key="batch")

# scANVI
scvi.model.SCANVI.setup_anndata(adata, layer="counts", batch_key="batch", labels_key="cell_type")

# totalVI
scvi.model.TOTALVI.setup_anndata(adata, layer="counts", protein_expression_obsm_key="protein")

# MultiVI (uses MuData)
scvi.model.MULTIVI.setup_mudata(mdata, rna_layer="counts", atac_layer="counts")

# PeakVI
scvi.model.PEAKVI.setup_anndata(adata, batch_key="batch")

# veloVI
scvi.external.VELOVI.setup_anndata(adata, spliced_layer="spliced", unspliced_layer="unspliced")
```

### Minimum Version Requirements

| Package | Minimum Version | Notes |
|---------|-----------------|-------|
| scvi-tools | 1.0.0 | Required for current API |
| scanpy | 1.9.0 | HVG selection improvements |
| anndata | 0.9.0 | Improved MuData support |
| torch | 2.0.0 | Performance improvements |
| mudata | 0.2.0 | Required for MultiVI |
| scvelo | 0.2.5 | Required for veloVI |
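
The table can be checked against the active environment. A minimal sketch, assuming versions start with dotted integers (pre-release tags and suffixes such as `+cu118` are ignored); `release_tuple` and `check_minimums` are hypothetical helpers.

```python
import re
from importlib.metadata import PackageNotFoundError, version

MINIMUMS = {
    "scvi-tools": "1.0.0",
    "scanpy": "1.9.0",
    "anndata": "0.9.0",
    "torch": "2.0.0",
    "mudata": "0.2.0",
    "scvelo": "0.2.5",
}


def release_tuple(text):
    """Hypothetical helper: '2.1.0+cu118' -> (2, 1, 0), padded to three parts."""
    # Assumption: the version string begins with dotted integers
    parts = tuple(int(p) for p in re.match(r"\d+(?:\.\d+)*", text).group().split("."))
    return parts + (0,) * (3 - len(parts))


def check_minimums(minimums):
    """Hypothetical helper: map each package to 'ok', 'outdated', or 'missing'."""
    status = {}
    for name, minimum in minimums.items():
        try:
            installed = version(name)
        except PackageNotFoundError:
            status[name] = "missing"
            continue
        # Tuples compare numerically, so 1.10.0 correctly sorts above 1.9.0
        ok = release_tuple(installed) >= release_tuple(minimum)
        status[name] = "ok" if ok else "outdated"
    return status


for package, state in check_minimums(MINIMUMS).items():
    print(f"{package}: {state}")
```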

### Check Your Versions

```python
import scvi
import scanpy as sc
import anndata
import torch

print(f"scvi-tools: {scvi.__version__}")
print(f"scanpy: {sc.__version__}")
print(f"anndata: {anndata.__version__}")
print(f"torch: {torch.__version__}")

# Check if using 1.x API
if hasattr(scvi.model.SCVI, 'setup_anndata'):
    print("Using scvi-tools 1.x API")
else:
    print("WARNING: Using deprecated 0.x API - please upgrade")
```

### Known Compatibility Issues

| Issue | Affected Versions | Solution |
|-------|-------------------|----------|
| `setup_anndata` not found | scvi-tools < 1.0 | Upgrade to 1.0+ |
| MuData errors | mudata < 0.2 | `pip install mudata>=0.2.0` |
| CUDA version mismatch | Any | Reinstall PyTorch for your CUDA |
| numpy 2.0 issues | Early 2024 builds | `pip install numpy<2.0` |
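
The CUDA and NumPy rows can be narrowed down from three values. A minimal sketch, assuming an NVIDIA setup; `diagnose` is a hypothetical helper that returns hints rather than definitive causes.

```python
def diagnose(torch_cuda_build, cuda_available, numpy_version):
    """Hypothetical helper: return a list of troubleshooting hints."""
    hints = []
    if torch_cuda_build is None:
        # torch.version.cuda is None when PyTorch was built without CUDA
        hints.append("PyTorch has no CUDA support: install a CUDA build")
    elif not cuda_available:
        # Assumption: a CUDA build that sees no GPU points to a driver problem
        hints.append(f"Check that the driver supports CUDA {torch_cuda_build}")
    if int(numpy_version.split(".")[0]) >= 2:
        hints.append('If imports fail, try: pip install "numpy<2.0"')
    return hints


print(diagnose("11.8", False, "1.26.4"))  # ['Check that the driver supports CUDA 11.8']
```

In a live session, call `diagnose(torch.version.cuda, torch.cuda.is_available(), numpy.__version__)`.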

### Upgrading scvi-tools

```bash
# Upgrade to latest
pip install --upgrade scvi-tools

# Upgrade core dependencies (this may replace a CUDA-specific torch build)
pip install --upgrade scvi-tools scanpy anndata torch

# If problems persist, do a clean install
pip uninstall scvi-tools
pip cache purge
pip install scvi-tools
```

## Testing Installation

```python
# Quick test with sample data
import scvi
import scanpy as sc

# Load test dataset
adata = scvi.data.heart_cell_atlas_subsampled()
print(f"Loaded test data: {adata.shape}")

# Setup and create model (quick test)
scvi.model.SCVI.setup_anndata(adata, layer="counts", batch_key="cell_source")
model = scvi.model.SCVI(adata, n_latent=10)
print("Model created successfully")

# Quick training test (1 epoch)
model.train(max_epochs=1)
print("Training works!")
```
