# Label Transfer and Reference Mapping with scANVI

This reference covers using scANVI for transferring cell type annotations from a reference atlas to query data.

## Overview

Reference mapping (also called "label transfer") uses a model trained on annotated reference data to predict cell types in new, unannotated query data. It is typically faster than re-clustering and annotating each dataset by hand, and it gives more consistent labels across studies.

scANVI suits this task because it:
- Embeds reference and query cells in a shared latent space
- Returns a probability for each candidate label, not just a single call
- Models batch effects between reference and query

## When to Use Reference Mapping

- You want to annotate a new dataset using an existing atlas
- You need consistent annotations across multiple studies
- You want to avoid re-clustering and manual annotation
- You want to reuse expert-curated reference annotations

## Workflow Options

1. **Train new model**: Train scANVI on the reference, then map the query
2. **Use pre-trained model**: Load an existing model (e.g., from Model Hub), then map the query
3. **scArches**: Extend an existing model with query data while keeping the reference weights frozen

## Option 1: Train scANVI on Reference

### Step 1: Prepare Reference Data

```python
import scvi
import scanpy as sc

# Load reference atlas
adata_ref = sc.read_h5ad("reference_atlas.h5ad")

# Check annotations
print(f"Reference cells: {adata_ref.n_obs}")
print(f"Cell types: {adata_ref.obs['cell_type'].nunique()}")
print(adata_ref.obs['cell_type'].value_counts())

# Ensure raw counts
adata_ref.layers["counts"] = adata_ref.raw.X.copy() if adata_ref.raw else adata_ref.X.copy()

# HVG selection
sc.pp.highly_variable_genes(
    adata_ref,
    n_top_genes=3000,
    flavor="seurat_v3",
    batch_key="batch" if "batch" in adata_ref.obs else None,
    layer="counts"
)
adata_ref = adata_ref[:, adata_ref.var["highly_variable"]].copy()
```
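
scVI, scANVI, and `flavor="seurat_v3"` all expect raw counts, so a quick check before training can save a wasted run. This is a minimal sketch of one heuristic: counts should be non-negative integers. The helper name `looks_like_raw_counts` and the toy values are hypothetical and not part of scvi-tools.

```python
def looks_like_raw_counts(values, tol=1e-6):
    """Hypothetical helper: True if every value is a non-negative integer (within tol)."""
    return all(v >= 0 and abs(v - round(v)) <= tol for v in values)


# Toy values (assumed for illustration)
raw_like = looks_like_raw_counts([0, 3.0, 12, 1])       # True
log_like = looks_like_raw_counts([0.0, 1.386, 2.565])   # False
```

If the counts layer is a CSR matrix, passing a slice of its stored values, such as `adata_ref.layers["counts"].data[:10000]`, is usually enough to catch log-normalized data.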

### Step 2: Train scANVI on Reference

```python
# First train scVI (unlabeled)
scvi.model.SCVI.setup_anndata(
    adata_ref,
    layer="counts",
    batch_key="batch"
)

scvi_ref = scvi.model.SCVI(adata_ref, n_latent=30)
scvi_ref.train(max_epochs=200)

# Initialize scANVI from scVI
scanvi_ref = scvi.model.SCANVI.from_scvi_model(
    scvi_ref,
    labels_key="cell_type",
    unlabeled_category="Unknown"
)

# Train scANVI
scanvi_ref.train(max_epochs=50)

# Save for later use
scanvi_ref.save("scanvi_reference_model/")
```
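
scANVI treats cells labeled with `unlabeled_category` as unlabeled, which offers a simple way to sanity-check the reference model: hide a fraction of known labels, train, and score predictions on the hidden cells. A minimal sketch follows; `mask_labels`, `holdout_accuracy`, the 10% fraction, and the toy labels are all assumptions.

```python
import random


def mask_labels(labels, fraction=0.1, unlabeled="Unknown", seed=0):
    """Hypothetical helper: replace a random fraction of labels with `unlabeled`."""
    rng = random.Random(seed)
    held_out = set(rng.sample(range(len(labels)), round(fraction * len(labels))))
    masked = [unlabeled if i in held_out else lab for i, lab in enumerate(labels)]
    return masked, sorted(held_out)


def holdout_accuracy(truth, predicted, held_out):
    """Hypothetical helper: fraction of held-out cells predicted correctly."""
    return sum(truth[i] == predicted[i] for i in held_out) / len(held_out)


# Toy labels (assumed): 20 cells, so 2 are hidden
truth = ["T cells"] * 10 + ["B cells"] * 10
masked, held_out = mask_labels(truth)
```

Store `masked` in a separate `.obs` column, pass that column as `labels_key`, and compare the model's predictions against the original labels at the `held_out` positions.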

### Step 3: Prepare Query Data

```python
# Load query data
adata_query = sc.read_h5ad("query_data.h5ad")

# CRITICAL: Use same genes as reference
common_genes = adata_ref.var_names.intersection(adata_query.var_names)
print(f"Common genes: {len(common_genes)}")

# Subset query to reference genes
adata_query = adata_query[:, adata_ref.var_names].copy()

# Handle missing genes (set to 0)
missing_genes = set(adata_ref.var_names) - set(adata_query.var_names)
if missing_genes:
    # Add missing genes with zero expression
    import numpy as np
    from scipy.sparse import csr_matrix
    
    zero_matrix = csr_matrix((adata_query.n_obs, len(missing_genes)))
    # ... concat and reorder to match reference
    
# Store counts
adata_query.layers["counts"] = adata_query.X.copy()
```
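
To make gene alignment concrete, here is a minimal sketch on plain lists: query-only genes are dropped, missing reference genes are filled with zeros, and columns follow the reference order. The helper `align_to_reference` and the toy counts are hypothetical; this illustrates the idea and is not the scvi-tools implementation.

```python
def align_to_reference(rows, query_genes, ref_genes):
    """Hypothetical helper: reorder columns to ref_genes, zero-filling missing genes."""
    position = {gene: i for i, gene in enumerate(query_genes)}
    return [
        [row[position[gene]] if gene in position else 0 for gene in ref_genes]
        for row in rows
    ]


# Toy data (assumed): MS4A1 is absent from the query, GAPDH is absent from the reference
ref_genes = ["CD3D", "MS4A1", "LYZ"]
query_genes = ["LYZ", "GAPDH", "CD3D"]
counts = [[5, 40, 0], [0, 35, 7]]

aligned = align_to_reference(counts, query_genes, ref_genes)
print(aligned)  # [[0, 0, 5], [7, 0, 0]]
```

A zero-filled gene looks the same to the model as an unexpressed gene, so a large number of missing genes can bias predictions.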

### Step 4: Map Query to Reference

```python
# Prepare query data for mapping
scvi.model.SCANVI.prepare_query_anndata(adata_query, scanvi_ref)

# Create query model from reference
scanvi_query = scvi.model.SCANVI.load_query_data(
    adata_query,
    scanvi_ref
)

# Fine-tune on query (optional but recommended)
scanvi_query.train(
    max_epochs=100,
    plan_kwargs={"weight_decay": 0.0}
)

# Get predictions
adata_query.obs["predicted_cell_type"] = scanvi_query.predict()

# Get prediction probabilities
soft_predictions = scanvi_query.predict(soft=True)
adata_query.obs["prediction_score"] = soft_predictions.max(axis=1)
```
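
Each row of the soft predictions is a probability distribution over reference labels, and `prediction_score` is its maximum. The sketch below reads one row as a dictionary and also reports the margin between the top two labels, which can flag cells split between similar types. The helper `summarize_soft` and the probabilities are assumptions for illustration.

```python
def summarize_soft(probs):
    """Hypothetical helper: return (top label, top probability, margin over runner-up)."""
    ranked = sorted(probs.items(), key=lambda item: item[1], reverse=True)
    (label, top), (_, second) = ranked[0], ranked[1]
    return label, top, top - second


# Toy probabilities (assumed) for two cells
clear_cell = summarize_soft({"T cells": 0.95, "NK cells": 0.04, "B cells": 0.01})
split_cell = summarize_soft({"T cells": 0.48, "NK cells": 0.46, "B cells": 0.06})
```

Both toy cells are called `T cells`, but the second has a margin of only 0.02, so its label deserves less trust.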

### Step 5: Evaluate Predictions

```python
# Confidence scores
print(f"Mean prediction confidence: {adata_query.obs['prediction_score'].mean():.3f}")

# Low confidence predictions
low_conf = adata_query.obs['prediction_score'] < 0.5
print(f"Low confidence cells: {low_conf.sum()} ({low_conf.mean()*100:.1f}%)")

# Visualize in the scANVI latent space
adata_query.obsm["X_scANVI"] = scanvi_query.get_latent_representation()
sc.pp.neighbors(adata_query, use_rep="X_scANVI")
sc.tl.umap(adata_query)
sc.pl.umap(adata_query, color=['predicted_cell_type', 'prediction_score'])
```
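
A global mean can hide a single poorly mapped population. This minimal sketch breaks confidence down by predicted type, reusing the 0.5 cutoff from the evaluation step; `confidence_by_type` and the toy scores are hypothetical.

```python
from collections import defaultdict
from statistics import mean


def confidence_by_type(labels, scores, threshold=0.5):
    """Hypothetical helper: label -> (n cells, mean score, fraction below threshold)."""
    grouped = defaultdict(list)
    for label, score in zip(labels, scores):
        grouped[label].append(score)
    return {
        label: (len(vals), mean(vals), sum(v < threshold for v in vals) / len(vals))
        for label, vals in grouped.items()
    }


# Toy predictions (assumed)
summary = confidence_by_type(
    ["T cells", "T cells", "B cells", "B cells"],
    [0.9, 0.8, 0.4, 0.6],
)
```

On real data, pass `adata_query.obs["predicted_cell_type"]` and `adata_query.obs["prediction_score"]`.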

## Option 2: Use Pre-Trained Models

### From Model Hub

```python
# scvi-tools maintains models on HuggingFace
# Check: https://huggingface.co/scvi-tools

# Example: Load pre-trained model
from huggingface_hub import hf_hub_download

model_path = hf_hub_download(
    repo_id="scvi-tools/example-model",
    filename="model.pt"
)

# Load model
model = scvi.model.SCANVI.load(model_path, adata=adata_query)
```

### From Published Atlas

```python
# Many atlases provide pre-trained models
# Example workflow with CellTypist-style model

# Download reference model
# model = scvi.model.SCANVI.load("atlas_model/", adata=adata_query)
```

## Option 3: scArches for Incremental Updates

scArches extends a reference model without retraining from scratch:

```python
# Load existing reference model
scanvi_ref = scvi.model.SCANVI.load("reference_model/")

# Surgery: prepare for query integration
scanvi_ref.freeze_layers()

# Map query data
scvi.model.SCANVI.prepare_query_anndata(adata_query, scanvi_ref)
scanvi_query = scvi.model.SCANVI.load_query_data(adata_query, scanvi_ref)

# Train only query-specific parameters
scanvi_query.train(
    max_epochs=200,
    plan_kwargs={"weight_decay": 0.0}
)
```
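
The idea behind training only query-specific parameters can be sketched with one toy layer: assume the last input columns of the weight matrix encode batch membership, and apply the gradient step to those columns alone. This is a plain SGD illustration under that assumption, not the scvi-tools implementation; `step_batch_columns` and all values are hypothetical.

```python
def step_batch_columns(weights, grads, n_batch_cols, lr=0.5):
    """Hypothetical helper: SGD step on the last n_batch_cols columns only."""
    first_trainable = len(weights[0]) - n_batch_cols
    return [
        [
            w - lr * g if j >= first_trainable else w  # earlier columns stay frozen
            for j, (w, g) in enumerate(zip(w_row, g_row))
        ]
        for w_row, g_row in zip(weights, grads)
    ]


# Toy layer (assumed): two gene columns and one query-batch column
weights = [[0.5, -0.2, 0.0], [0.1, 0.3, 0.0]]
grads = [[1.0, 1.0, 1.0], [1.0, 1.0, -1.0]]

updated = step_batch_columns(weights, grads, n_batch_cols=1)
print(updated)  # [[0.5, -0.2, -0.5], [0.1, 0.3, 0.5]]
```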

## Visualize Reference and Query Together

```python
# Concatenate for joint visualization
adata_ref.obs["dataset"] = "reference"
adata_query.obs["dataset"] = "query"

# Get latent representations
adata_ref.obsm["X_scANVI"] = scanvi_ref.get_latent_representation()
adata_query.obsm["X_scANVI"] = scanvi_query.get_latent_representation()

# Combine
adata_combined = sc.concat([adata_ref, adata_query])

# Compute combined UMAP
sc.pp.neighbors(adata_combined, use_rep="X_scANVI")
sc.tl.umap(adata_combined)

# Plot
sc.pl.umap(
    adata_combined,
    color=["dataset", "cell_type", "predicted_cell_type"],
    ncols=2
)
```

## Quality Control for Predictions

### Confidence Filtering

```python
# Filter predictions by confidence
confidence_threshold = 0.7

high_conf = adata_query[adata_query.obs['prediction_score'] >= confidence_threshold].copy()
low_conf = adata_query[adata_query.obs['prediction_score'] < confidence_threshold].copy()

print(f"High confidence: {len(high_conf)} ({len(high_conf)/len(adata_query)*100:.1f}%)")
print(f"Low confidence: {len(low_conf)} ({len(low_conf)/len(adata_query)*100:.1f}%)")
```
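
Dropping low-confidence cells is not the only option: you can keep them and relabel them as `Unknown`, and check how many cells each cutoff retains before committing to one. A minimal sketch, where `apply_threshold`, `retention`, and the toy scores are assumptions:

```python
def apply_threshold(labels, scores, threshold=0.7, unknown="Unknown"):
    """Hypothetical helper: keep a label only if its score meets the threshold."""
    return [lab if s >= threshold else unknown for lab, s in zip(labels, scores)]


def retention(scores, thresholds):
    """Hypothetical helper: fraction of cells kept at each threshold."""
    return {t: sum(s >= t for s in scores) / len(scores) for t in thresholds}


# Toy predictions (assumed)
labels = ["T cells", "B cells", "Monocytes", "T cells"]
scores = [0.95, 0.72, 0.55, 0.40]

final_labels = apply_threshold(labels, scores)
kept = retention(scores, (0.5, 0.7, 0.9))
print(final_labels)  # ['T cells', 'B cells', 'Unknown', 'Unknown']
print(kept)          # {0.5: 0.75, 0.7: 0.5, 0.9: 0.25}
```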

### Marker Validation

```python
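# Validate predictions with known markers.
# Keys must match the reference label names; markers outside the
# reference gene set are skipped once the query has been aligned.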
markers = {
    'T cells': ['CD3D', 'CD3E'],
    'B cells': ['CD19', 'MS4A1'],
    'Monocytes': ['CD14', 'LYZ']
}

for ct, genes in markers.items():
    ct_cells = adata_query[adata_query.obs['predicted_cell_type'] == ct]
    if len(ct_cells) > 0:
        for gene in genes:
            if gene in adata_query.var_names:
                expr = ct_cells[:, gene].X.mean()
                print(f"{ct} - {gene}: {expr:.3f}")
```
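
A mean on its own is hard to interpret without a baseline. One option is to normalize each cell by its total counts and compare marker expression inside the predicted type against all other cells as a log2 ratio. This is a sketch; `marker_enrichment`, the target sum, the pseudocount, and the toy counts are assumptions.

```python
import math
from statistics import mean


def marker_enrichment(counts, totals, labels, cell_type, target_sum=1e4, pseudocount=1.0):
    """Hypothetical helper: log2 ratio of mean normalized expression, in-type vs. rest."""
    norm = [c / t * target_sum for c, t in zip(counts, totals)]
    inside = [x for x, lab in zip(norm, labels) if lab == cell_type]
    outside = [x for x, lab in zip(norm, labels) if lab != cell_type]
    return math.log2((mean(inside) + pseudocount) / (mean(outside) + pseudocount))


# Toy CD3D counts and per-cell totals (assumed)
cd3d = [30, 20, 0, 2]
totals = [10000, 20000, 10000, 20000]
labels = ["T cells", "T cells", "B cells", "B cells"]

enrichment = marker_enrichment(cd3d, totals, labels, "T cells")
```

A clearly positive value supports the prediction; a value near zero or below suggests the label does not match the marker.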

## Complete Pipeline

```python
def transfer_labels(
    adata_ref,
    adata_query,
    cell_type_key="cell_type",
    batch_key=None,
    n_top_genes=3000,
    confidence_threshold=0.5
):
    """
    Transfer cell type labels from reference to query.
    
    Parameters
    ----------
    adata_ref : AnnData
        Annotated reference data, with raw counts in .X
    adata_query : AnnData
        Unannotated query data, with raw counts in .X
    cell_type_key : str
        Column with cell type annotations in reference
    batch_key : str, optional
        Batch column; must exist in both reference and query .obs
    n_top_genes : int
        Number of HVGs
    confidence_threshold : float
        Minimum confidence for predictions
        
    Returns
    -------
    AnnData with predictions
    """
    import scvi
    import scanpy as sc
    
    # Prepare reference
    adata_ref = adata_ref.copy()
    adata_ref.layers["counts"] = adata_ref.X.copy()
    
    sc.pp.highly_variable_genes(
        adata_ref,
        n_top_genes=n_top_genes,
        flavor="seurat_v3",
        batch_key=batch_key,
        layer="counts"
    )
    adata_ref = adata_ref[:, adata_ref.var["highly_variable"]].copy()
    
    # Train reference model
    scvi.model.SCVI.setup_anndata(adata_ref, layer="counts", batch_key=batch_key)
    scvi_ref = scvi.model.SCVI(adata_ref, n_latent=30)
    scvi_ref.train(max_epochs=200)
    
    scanvi_ref = scvi.model.SCANVI.from_scvi_model(
        scvi_ref,
        labels_key=cell_type_key,
        unlabeled_category="Unknown"
    )
    scanvi_ref.train(max_epochs=50)
    
    # Prepare query
    adata_query = adata_query[:, adata_ref.var_names].copy()
    adata_query.layers["counts"] = adata_query.X.copy()
    
    # Map query
    scvi.model.SCANVI.prepare_query_anndata(adata_query, scanvi_ref)
    scanvi_query = scvi.model.SCANVI.load_query_data(adata_query, scanvi_ref)
    scanvi_query.train(max_epochs=100, plan_kwargs={"weight_decay": 0.0})
    
    # Get predictions
    adata_query.obs["predicted_cell_type"] = scanvi_query.predict()
    soft = scanvi_query.predict(soft=True)
    adata_query.obs["prediction_score"] = soft.max(axis=1)
    
    # Mark low confidence
    adata_query.obs["confident_prediction"] = adata_query.obs["prediction_score"] >= confidence_threshold
    
    # Add latent representation
    adata_query.obsm["X_scANVI"] = scanvi_query.get_latent_representation()
    
    return adata_query, scanvi_ref, scanvi_query

# Usage
adata_annotated, ref_model, query_model = transfer_labels(
    adata_ref,
    adata_query,
    cell_type_key="cell_type"
)

# Visualize
sc.pp.neighbors(adata_annotated, use_rep="X_scANVI")
sc.tl.umap(adata_annotated)
sc.pl.umap(adata_annotated, color=['predicted_cell_type', 'prediction_score'])
```

## Troubleshooting

| Issue | Cause | Solution |
|-------|-------|----------|
| Many low-confidence predictions | Query has novel cell types | Manually annotate low-confidence cells |
| Wrong predictions | Reference doesn't match tissue | Use tissue-appropriate reference |
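| Few genes shared with reference | Different gene naming (e.g., Ensembl IDs vs. symbols) | Convert gene IDs to the reference's convention |
| All cells get the same prediction | Query too different from reference | Check data quality, try a different reference |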
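
For gene naming mismatches, a minimal sketch: strip Ensembl version suffixes, map IDs to symbols, and measure overlap with the reference before and after. The helpers, the IDs, and the `id_to_symbol` table are hypothetical placeholders; a real table would come from your annotation source.

```python
import re

# Matches Ensembl gene IDs with an optional version suffix
ENSEMBL_ID = re.compile(r"^(ENS[A-Z]*G\d+)(\.\d+)?$")


def to_symbols(names, id_to_symbol):
    """Hypothetical helper: map Ensembl IDs to symbols, leaving other names unchanged."""
    converted = []
    for name in names:
        match = ENSEMBL_ID.match(name)
        converted.append(id_to_symbol.get(match.group(1), name) if match else name)
    return converted


def overlap_fraction(query_genes, ref_genes):
    """Hypothetical helper: fraction of reference genes found in the query."""
    return len(set(query_genes) & set(ref_genes)) / len(set(ref_genes))


# Placeholder IDs and symbols (assumed, not real annotations)
id_to_symbol = {"ENSG00000000001": "GENE_A", "ENSG00000000002": "GENE_B"}
query_genes = ["ENSG00000000001.4", "ENSG00000000002", "ENSG00000000003"]
ref_genes = ["GENE_A", "GENE_B", "GENE_C", "GENE_D"]

converted = to_symbols(query_genes, id_to_symbol)
before = overlap_fraction(query_genes, ref_genes)  # 0.0
after = overlap_fraction(converted, ref_genes)     # 0.5
```

Several IDs can map to one symbol, so call `adata_query.var_names_make_unique()` after assigning the converted names.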

## Key References

- Xu et al. (2021) "Probabilistic harmonization and annotation of single-cell transcriptomics data with deep generative models"
- Lotfollahi et al. (2022) "Mapping single-cell data to reference atlases by transfer learning"
