# Multiome Analysis with MultiVI

This reference covers joint RNA and ATAC-seq analysis from multiome experiments using MultiVI.

## Overview

MultiVI is a deep generative model for analyzing multiome data (simultaneous RNA-seq and ATAC-seq from the same cells). It:
- Learns a joint latent representation across modalities
- Handles missing modalities (RNA-only or ATAC-only cells)
- Enables batch correction across experiments
- Supports imputation of missing modalities

## Prerequisites

```python
import scvi
import scanpy as sc
import mudata as md
import numpy as np

# Report the installed scvi-tools version
print(f"scvi-tools version: {scvi.__version__}")
```

## Data Formats

### Option 1: MuData (Recommended)

```python
# Read the multiome experiment from an .h5mu file
h5mu_path = "multiome.h5mu"
mdata = md.read(h5mu_path)

# Expected modalities:
#   mdata.mod['rna']  -> AnnData holding RNA counts
#   mdata.mod['atac'] -> AnnData holding ATAC counts
print(f"RNA: {mdata.mod['rna'].shape}")
print(f"ATAC: {mdata.mod['atac'].shape}")
```

### Option 2: Separate AnnData Objects

```python
# Load separately
adata_rna = sc.read_h5ad("rna.h5ad")
adata_atac = sc.read_h5ad("atac.h5ad")

# Ensure same cells in same order
common_cells = adata_rna.obs_names.intersection(adata_atac.obs_names)
adata_rna = adata_rna[common_cells].copy()
adata_atac = adata_atac[common_cells].copy()

# Wrap in MuData: the steps below read mdata.mod['rna'] and mdata.mod['atac']
mdata = md.MuData({"rna": adata_rna, "atac": adata_atac})
```

## Step 1: Prepare RNA Data

```python
# RNA preprocessing (standard scvi-tools pipeline)
adata_rna = mdata.mod['rna'].copy()

# Filter low-quality cells and rarely detected genes
sc.pp.filter_cells(adata_rna, min_genes=200)
sc.pp.filter_genes(adata_rna, min_cells=3)

# Store counts (assumes .X holds raw counts)
adata_rna.layers["counts"] = adata_rna.X.copy()

# Select HVGs per batch only when a batch column exists
batch_key = "batch" if "batch" in adata_rna.obs.columns else None

# HVG selection on the counts layer
sc.pp.highly_variable_genes(
    adata_rna,
    n_top_genes=4000,
    flavor="seurat_v3",
    layer="counts",
    batch_key=batch_key
)

# Subset to HVGs
adata_rna = adata_rna[:, adata_rna.var['highly_variable']].copy()
```

## Step 2: Prepare ATAC Data

```python
# ATAC preprocessing on a copy of the modality
max_peaks = 50000
adata_atac = mdata.mod['atac'].copy()

# Drop peaks detected in fewer than 10 cells
sc.pp.filter_genes(adata_atac, min_cells=10)

# Convert counts to 0/1 accessibility
is_open = adata_atac.X > 0
adata_atac.X = is_open.astype(np.float32)

# Keep only the peaks that are open in the most cells
if adata_atac.n_vars > max_peaks:
    cells_per_peak = np.asarray(adata_atac.X.sum(axis=0)).ravel()
    keep = cells_per_peak.argsort()[-max_peaks:]
    adata_atac = adata_atac[:, keep].copy()

# Save the binarized matrix as the "counts" layer
adata_atac.layers["counts"] = adata_atac.X.copy()
```

## Step 3: Create Combined MuData

```python
# Restrict both modalities to the cells they share, in the same order
shared_cells = adata_rna.obs_names.intersection(adata_atac.obs_names)
adata_rna, adata_atac = (
    modality[shared_cells].copy() for modality in (adata_rna, adata_atac)
)

# Bundle the modalities into a single MuData object
modality_data = {"rna": adata_rna, "atac": adata_atac}
mdata = md.MuData(modality_data)

print(f"Combined multiome: {mdata.n_obs} cells")
print(f"RNA features: {mdata.mod['rna'].n_vars}")
print(f"ATAC features: {mdata.mod['atac'].n_vars}")
```

## Step 4: Setup MultiVI

```python
# The batch key is optional: use it only when the RNA modality has the column
batch_key = "batch" if "batch" in mdata.mod["rna"].obs.columns else None

# Setup MuData for MultiVI
# `modalities` maps each argument to the modality it is read from
scvi.model.MULTIVI.setup_mudata(
    mdata,
    rna_layer="counts",
    atac_layer="counts",
    batch_key=batch_key,
    modalities={
        "rna_layer": "rna",
        "batch_key": "rna",
        "atac_layer": "atac"
    }
)
```

## Step 5: Train MultiVI

```python
# Architecture settings
model_kwargs = dict(n_latent=20, n_layers_encoder=2, n_layers_decoder=2)

# Training settings
train_kwargs = dict(
    max_epochs=300,
    batch_size=128,
    early_stopping=True,
    early_stopping_patience=10,
)

# Build and fit the model
model = scvi.model.MULTIVI(mdata, **model_kwargs)
model.train(**train_kwargs)

# Plot the training ELBO to inspect convergence
elbo_history = model.history['elbo_train']
elbo_history.plot()
```

## Step 6: Get Joint Representation

```python
# Latent representation
latent = model.get_latent_representation()

# Add to MuData
mdata.obsm["X_MultiVI"] = latent

# Clustering on joint space
sc.pp.neighbors(mdata, use_rep="X_MultiVI")
sc.tl.umap(mdata)
sc.tl.leiden(mdata, resolution=1.0)

# Per-modality .obs columns are not available under their plain name in the
# global mdata.obs, so copy the batch labels over before plotting
color_keys = ['leiden']
rna_obs = mdata.mod['rna'].obs
if 'batch' in rna_obs.columns:
    mdata.obs['batch'] = rna_obs['batch']
    color_keys.append('batch')

# Visualize
sc.pl.umap(mdata, color=color_keys, ncols=2)
```

## Step 7: Modality-Specific Analysis

### Impute Missing Modality

```python
# Impute RNA expression for ATAC-only cells
# (Useful when integrating with ATAC-only datasets)
imputed_rna = model.get_normalized_expression(
    modality="rna"
)

# Impute accessibility for RNA-only cells
imputed_atac = model.get_accessibility_estimates()
```

### Differential Analysis

```python
# Compare Leiden cluster "0" against cluster "1" in both modalities
comparison = dict(groupby="leiden", group1="0", group2="1")

# RNA: differential expression
de_results = model.differential_expression(**comparison)

# ATAC: differential accessibility
da_results = model.differential_accessibility(**comparison)
```

## Handling Partial Data

MultiVI can integrate single-modality datasets (RNA-only or ATAC-only) together with paired multiome data:

```python
# Dataset 1: Full multiome
# Dataset 2: RNA only
# Dataset 3: ATAC only

# Mark missing modalities
mdata.obs['modality'] = 'paired'  # For cells with both
# For RNA-only cells, ATAC data should be missing/NaN
# For ATAC-only cells, RNA data should be missing/NaN

# MultiVI handles this automatically during training
```

## Complete Pipeline

```python
def analyze_multiome(
    adata_rna,
    adata_atac,
    batch_key=None,
    n_top_genes=4000,
    n_top_peaks=50000,
    n_latent=20,
    max_epochs=300
):
    """
    Complete multiome analysis with MultiVI.

    Parameters
    ----------
    adata_rna : AnnData
        RNA count data
    adata_atac : AnnData
        ATAC peak data
    batch_key : str, optional
        Batch column name in ``adata_rna.obs``
    n_top_genes : int
        Number of HVGs for RNA
    n_top_peaks : int
        Number of top peaks for ATAC
    n_latent : int
        Latent dimensions
    max_epochs : int
        Maximum training epochs

    Returns
    -------
    mdata : MuData
        Combined data with the joint representation in
        ``obsm["X_MultiVI"]``, plus UMAP and Leiden results
    model : MULTIVI
        Trained model

    Raises
    ------
    ValueError
        If the two inputs share no cell names
    """
    import scvi
    import scanpy as sc
    import mudata as md
    import numpy as np

    # Get common cells
    common_cells = adata_rna.obs_names.intersection(adata_atac.obs_names)
    if len(common_cells) == 0:
        raise ValueError(
            "adata_rna and adata_atac share no cells; check that obs_names match"
        )
    adata_rna = adata_rna[common_cells].copy()
    adata_atac = adata_atac[common_cells].copy()

    # RNA preprocessing
    sc.pp.filter_genes(adata_rna, min_cells=3)
    adata_rna.layers["counts"] = adata_rna.X.copy()

    if batch_key:
        sc.pp.highly_variable_genes(
            adata_rna, n_top_genes=n_top_genes,
            flavor="seurat_v3", layer="counts", batch_key=batch_key
        )
    else:
        sc.pp.normalize_total(adata_rna, target_sum=1e4)
        sc.pp.log1p(adata_rna)
        sc.pp.highly_variable_genes(adata_rna, n_top_genes=n_top_genes)
        # Normalization was only needed for HVG selection; restore the counts
        adata_rna.X = adata_rna.layers["counts"].copy()

    adata_rna = adata_rna[:, adata_rna.var['highly_variable']].copy()

    # ATAC preprocessing: filter rare peaks, then binarize
    sc.pp.filter_genes(adata_atac, min_cells=10)
    adata_atac.X = (adata_atac.X > 0).astype(np.float32)

    # Keep the peaks that are open in the most cells
    if adata_atac.n_vars > n_top_peaks:
        peak_acc = np.array(adata_atac.X.sum(axis=0)).flatten()
        top_idx = np.argsort(peak_acc)[-n_top_peaks:]
        adata_atac = adata_atac[:, top_idx].copy()

    adata_atac.layers["counts"] = adata_atac.X.copy()

    # Create MuData
    mdata = md.MuData({"rna": adata_rna, "atac": adata_atac})

    # Setup and train
    scvi.model.MULTIVI.setup_mudata(
        mdata,
        rna_layer="counts",
        atac_layer="counts",
        batch_key=batch_key,
        modalities={"rna_layer": "rna", "batch_key": "rna", "atac_layer": "atac"}
    )

    model = scvi.model.MULTIVI(mdata, n_latent=n_latent)
    model.train(max_epochs=max_epochs, early_stopping=True)

    # Add representation
    mdata.obsm["X_MultiVI"] = model.get_latent_representation()

    # Cluster
    sc.pp.neighbors(mdata, use_rep="X_MultiVI")
    sc.tl.umap(mdata)
    sc.tl.leiden(mdata)

    # Expose batch labels in the global .obs so plots can be colored by them
    if batch_key:
        mdata.obs[batch_key] = mdata.mod["rna"].obs[batch_key]

    return mdata, model


# Usage: run the pipeline with "sample" as the batch column
mdata, model = analyze_multiome(adata_rna, adata_atac, batch_key="sample")

# Color the joint UMAP by cluster and by sample
umap_colors = ['leiden', 'sample']
sc.pl.umap(mdata, color=umap_colors)
```

## Peak-to-Gene Linking

```python
# Link ATAC peaks to genes based on correlation in latent space
# This identifies regulatory relationships

def link_peaks_to_genes(model, mdata, distance_threshold=100000):
    """
    Link peaks to nearby genes based on correlation.

    Parameters
    ----------
    model : MULTIVI
        Trained model
    mdata : MuData
        Multiome data
    distance_threshold : int
        Maximum distance (bp) to link peak to gene

    Returns
    -------
    DataFrame of peak-gene links
    """
    # Get imputed values
    rna_imputed = model.get_normalized_expression()
    atac_imputed = model.get_accessibility_estimates()

    # Correlate peak accessibility with gene expression
    # for peaks near gene promoters
    # ... (requires genomic coordinates)

    return peak_gene_links
```

## Troubleshooting

| Issue | Cause | Solution |
|-------|-------|----------|
| Different cell counts | Cells missing in one modality | Use common cells only |
| Training instability | Imbalanced modalities | Normalize feature counts |
| Poor clustering | Too few features | Increase n_top_genes/peaks |
| Memory error | Large ATAC matrix | Reduce peak count, store the matrix in a sparse format |
| Batch dominates | Strong technical effects | Ensure batch_key is set |

## Key References

- Ashuach et al. (2023) "MultiVI: deep generative model for the integration of multimodal data"
