# RNA Velocity with veloVI

This reference covers RNA velocity analysis with veloVI, a deep generative model that infers per-gene splicing kinetics and attaches uncertainty estimates to the resulting velocities.

## Overview

RNA velocity estimates the future state of cells by modeling:
- **Unspliced RNA**: Newly transcribed, contains introns
- **Spliced RNA**: Mature mRNA, introns removed

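The unspliced-to-spliced ratio, compared with the gene's steady-state ratio, indicates the direction of change: an excess of unspliced RNA suggests upregulation, and a deficit suggests downregulation.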
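A minimal sketch of this rule, assuming the standard splicing model `ds/dt = beta * u - gamma * s` (`u` unspliced, `s` spliced, `beta` splicing rate, `gamma` degradation rate). The function names and rate values are hypothetical; in practice the rates are fitted per gene.

```python
def spliced_velocity(u, s, beta, gamma):
    """Rate of change of spliced RNA (hypothetical helper)."""
    return beta * u - gamma * s


def direction(u, s, beta, gamma, tol=1e-9):
    """Label a gene by the sign of its velocity (hypothetical helper)."""
    v = spliced_velocity(u, s, beta, gamma)
    if v > tol:
        return "up"
    if v < -tol:
        return "down"
    return "steady"


# Assumed rates: the steady-state ratio u/s is gamma/beta = 0.5
beta, gamma = 1.0, 0.5
labels = [direction(u, 4.0, beta, gamma) for u in (3.0, 2.0, 1.0)]
print(labels)  # ['up', 'steady', 'down']
```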

## Why veloVI?

Traditional methods (velocyto, scVelo) have limitations:
- Assume steady-state or dynamical model
- Sensitive to noise
- Don't handle batch effects

veloVI addresses these with:
- Probabilistic modeling
- Better uncertainty quantification
- Integration with scVI framework
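To illustrate what probabilistic modeling adds over a point estimate, the sketch below summarizes velocity over many draws of the fitted abundances. The Gaussian draws, rates, and helper name are assumptions standing in for real posterior samples.

```python
import random
import statistics


def summarize_velocity(u_draws, s_draws, beta, gamma):
    """Return mean, standard deviation, and fraction of positive draws (hypothetical helper)."""
    v = [beta * u - gamma * s for u, s in zip(u_draws, s_draws)]
    frac_positive = sum(x > 0 for x in v) / len(v)
    return statistics.fmean(v), statistics.stdev(v), frac_positive


rng = random.Random(0)
n = 1000
# Assumption: Gaussian noise stands in for posterior samples
s_draws = [rng.gauss(4.0, 0.2) for _ in range(n)]
u_far = [rng.gauss(3.0, 0.2) for _ in range(n)]    # far from steady state
u_near = [rng.gauss(2.05, 0.2) for _ in range(n)]  # close to steady state

far = summarize_velocity(u_far, s_draws, beta=1.0, gamma=0.5)
near = summarize_velocity(u_near, s_draws, beta=1.0, gamma=0.5)
print(far, near)
```

Both cases have a positive expected velocity, but only the first has a sign that holds up across draws.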

## Prerequisites

```python
import scvi
import scvelo as scv
import scanpy as sc
import numpy as np
import matplotlib.pyplot as plt

print(f"scvi-tools version: {scvi.__version__}")
print(f"scvelo version: {scv.__version__}")
```

## Step 1: Generate Spliced/Unspliced Counts

### From BAM Files (velocyto)

```bash
# Run velocyto on Cell Ranger output
velocyto run10x /path/to/cellranger_output /path/to/genes.gtf

# Output: velocyto.loom file with spliced/unspliced layers
```

### From kb-python (kallisto|bustools)

```bash
# Faster alternative using kallisto
kb count \
    --workflow lamanno \
    -i index.idx \
    -g t2g.txt \
    -c1 spliced_t2c.txt \
    -c2 unspliced_t2c.txt \
    -x 10xv3 \
    -o output \
    R1.fastq.gz R2.fastq.gz
```

## Step 2: Load Velocity Data

```python
# Option 1: load the loom file from velocyto
adata = scv.read("velocyto_output.loom")

# Option 2: load the kb-python output instead (uncomment to use)
# adata = sc.read_h5ad("adata.h5ad")

# Spliced counts are expected in adata.layers["spliced"]
# Unspliced counts are expected in adata.layers["unspliced"]

# Check layers
print("Available layers:", list(adata.layers.keys()))
print(f"Spliced shape: {adata.layers['spliced'].shape}")
print(f"Unspliced shape: {adata.layers['unspliced'].shape}")
```

### Merge with Existing AnnData

```python
# If you have separate loom and h5ad
ldata = scv.read("velocyto.loom")
adata = sc.read_h5ad("processed.h5ad")

# Merge velocity data into processed adata
adata = scv.utils.merge(adata, ldata)
```
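The merge matches cells by name, so it is worth confirming that barcodes overlap first. A rough check, assuming velocyto-style names (`sample:BARCODEx`) and Cell Ranger-style names (`BARCODE-1`); `core_barcode` and the example names are hypothetical.

```python
import re


def core_barcode(name):
    """Strip a sample prefix and a trailing 'x' or '-N' suffix (hypothetical helper)."""
    name = name.split(":")[-1]
    return re.sub(r"(x|-\d+)$", "", name)


# Assumed name formats; replace with ldata.obs_names and adata.obs_names
loom_names = ["sample1:AAACCTGAx", "sample1:TTTGGCCAx"]
h5ad_names = ["AAACCTGA-1", "GGGTTTAA-1"]

shared = {core_barcode(n) for n in loom_names} & {core_barcode(n) for n in h5ad_names}
print(shared)  # {'AAACCTGA'}
```

With several samples, run the check per sample, since the same barcode can recur across libraries.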

## Step 3: Preprocessing for Velocity

```python
# Filter and normalize
scv.pp.filter_and_normalize(
    adata,
    min_shared_counts=20,
    n_top_genes=2000
)

# Compute moments (for scVelo comparison)
scv.pp.moments(adata, n_pcs=30, n_neighbors=30)
```
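First-order moments are neighborhood averages that denoise the counts, and per-gene min-max scaling puts them on a common range. A toy version of both operations, assuming an unweighted neighbor graph that includes each cell itself; the helper names and matrix are hypothetical and not scVelo's implementation.

```python
def first_moments(counts, neighbors):
    """Average each cell with its neighbors (hypothetical helper)."""
    n_genes = len(counts[0])
    smoothed = []
    for i, nbrs in enumerate(neighbors):
        pool = [i, *nbrs]  # assumption: the cell counts as its own neighbor
        smoothed.append(
            [sum(counts[j][g] for j in pool) / len(pool) for g in range(n_genes)]
        )
    return smoothed


def min_max_scale(matrix):
    """Scale each column (gene) to [0, 1]; constant columns map to 0."""
    columns = list(zip(*matrix))
    lows = [min(c) for c in columns]
    spans = [(max(c) - min(c)) or 1.0 for c in columns]
    return [[(x - lo) / sp for x, lo, sp in zip(row, lows, spans)] for row in matrix]


counts = [[0, 10], [2, 20], [4, 60]]  # 3 cells x 2 genes
neighbors = [[1], [0, 2], [1]]

ms = first_moments(counts, neighbors)
scaled = min_max_scale(ms)
print(ms)      # [[1.0, 15.0], [2.0, 30.0], [3.0, 40.0]]
print(scaled)  # [[0.0, 0.0], [0.5, 0.6], [1.0, 1.0]]
```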

## Step 4: Run veloVI

### Setup AnnData

```python
# Setup for veloVI
scvi.model.VELOVI.setup_anndata(
    adata,
    spliced_layer="spliced",
    unspliced_layer="unspliced"
)
```

### Train Model

```python
# Create and train veloVI model
vae = scvi.model.VELOVI(adata)

vae.train(
    max_epochs=500,
    early_stopping=True,
    batch_size=256
)

# Check training
vae.history["elbo_train"].plot()
```

### Get Velocity Estimates

```python
# Get latent time
latent_time = vae.get_latent_time(n_samples=25)
adata.obs["veloVI_latent_time"] = latent_time

# Get velocity
velocities = vae.get_velocity(n_samples=25)
adata.layers["veloVI_velocity"] = velocities

# Get expression states
adata.layers["veloVI_expression"] = vae.get_expression_fit(n_samples=25)
```

## Step 5: Visualize Velocity

### Velocity Streamlines

```python
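# Compute UMAP if not present (reuses the neighbor graph from preprocessing)
if "X_umap" not in adata.obsm:
    sc.tl.umap(adata)

# Compute velocity graph
scv.tl.velocity_graph(adata, vkey="veloVI_velocity")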

# Plot streamlines on UMAP
scv.pl.velocity_embedding_stream(
    adata,
    basis="umap",
    vkey="veloVI_velocity",
    color="cell_type"
)
```
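The velocity graph scores how well each cell's velocity points toward each of its neighbors in expression space. A simplified sketch using plain cosine similarity; scVelo may apply additional centering or transforms, and the helper names and data are hypothetical.

```python
import math


def cosine(a, b):
    """Cosine similarity; 0.0 if either vector has zero length."""
    norm = math.hypot(*a) * math.hypot(*b)
    return sum(x * y for x, y in zip(a, b)) / norm if norm else 0.0


def transition_scores(expression, velocity, neighbors):
    """Score each cell-to-neighbor edge (hypothetical helper)."""
    scores = {}
    for i, nbrs in enumerate(neighbors):
        for j in nbrs:
            # Displacement from cell i to cell j in expression space
            delta = [b - a for a, b in zip(expression[i], expression[j])]
            scores[(i, j)] = cosine(velocity[i], delta)
    return scores


expression = [[1.0, 1.0], [2.0, 1.0], [0.0, 1.0]]
velocity = [[1.0, 0.0]] * 3  # every cell is increasing gene 0
scores = transition_scores(expression, velocity, [[1, 2], [0], [0]])
print(scores)  # {(0, 1): 1.0, (0, 2): -1.0, (1, 0): -1.0, (2, 0): 1.0}
```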

### Velocity Arrows

```python
# Individual cell arrows
scv.pl.velocity_embedding(
    adata,
    basis="umap",
    vkey="veloVI_velocity",
    arrow_length=3,
    arrow_size=2,
    color="cell_type"
)
```

### Latent Time

```python
# Plot latent time (pseudotime from velocity)
sc.pl.umap(adata, color="veloVI_latent_time", cmap="viridis")
```

## Step 6: Compare with scVelo

```python
# Run standard scVelo for comparison
scv.tl.velocity(adata, mode="dynamical")
scv.tl.velocity_graph(adata)

# Compare velocity fields
fig, axes = plt.subplots(1, 2, figsize=(12, 5))

scv.pl.velocity_embedding_stream(
    adata, basis="umap", ax=axes[0], 
    title="scVelo", show=False
)

scv.pl.velocity_embedding_stream(
    adata, basis="umap", vkey="veloVI_velocity",
    ax=axes[1], title="veloVI", show=False
)

plt.tight_layout()
```
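Streamline plots can look alike even when the underlying vectors differ, so a numeric comparison may help. A minimal sketch of per-cell cosine agreement between two velocity matrices, assuming genes that a method did not fit are stored as NaN; `velocity_agreement` is hypothetical.

```python
import math


def velocity_agreement(v_a, v_b):
    """Per-cell cosine similarity over genes defined in both matrices (hypothetical helper)."""
    result = []
    for row_a, row_b in zip(v_a, v_b):
        # Assumption: unfitted genes are NaN and should be skipped
        pairs = [
            (a, b) for a, b in zip(row_a, row_b)
            if not (math.isnan(a) or math.isnan(b))
        ]
        norm = math.hypot(*(a for a, _ in pairs)) * math.hypot(*(b for _, b in pairs))
        result.append(sum(a * b for a, b in pairs) / norm if norm else math.nan)
    return result


nan = math.nan
scvelo_v = [[1.0, 2.0, nan], [1.0, 0.0, nan]]
velovi_v = [[2.0, 4.0, 1.0], [-1.0, 0.0, 5.0]]
agreement = velocity_agreement(scvelo_v, velovi_v)
print(agreement)
```

Values near 1 mean the two methods point the cell in the same direction; values near -1 mean they disagree.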

## Step 7: Gene-Level Analysis

### Velocity Phase Portraits

```python
# Plot phase portrait for specific genes
genes = ["SOX2", "PAX6", "DCX", "NEUROD1"]

scv.pl.velocity(
    adata,
    var_names=genes,
    vkey="veloVI_velocity",
    colorbar=True
)
```
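A phase portrait plots unspliced against spliced abundance; cells being induced sit above the steady-state line `u = (gamma / beta) * s`, and cells well into repression sit below it. The sketch below simulates an idealized gene with Euler steps to show this; the rates, switch time, and `simulate` helper are assumptions.

```python
def simulate(alpha, beta, gamma, t_switch, t_end, dt=0.01):
    """Euler-integrate u and s; transcription stops at t_switch (hypothetical helper)."""
    u = s = 0.0
    trajectory = []
    for step in range(round(t_end / dt)):
        rate = alpha if step * dt < t_switch else 0.0
        du = rate - beta * u
        ds = beta * u - gamma * s
        u, s = u + dt * du, s + dt * ds
        trajectory.append((u, s))
    return trajectory


# Assumed kinetic parameters
beta, gamma = 1.0, 0.5
trajectory = simulate(alpha=2.0, beta=beta, gamma=gamma, t_switch=10.0, t_end=20.0)

# Vertical distance from the steady-state line
residual = [u - (gamma / beta) * s for u, s in trajectory]
print(residual[199] > 0)   # True (t = 2, induction)
print(residual[1499] < 0)  # True (t = 15, repression)
```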

### Gene Dynamics

```python
# Plot expression over latent time
for gene in genes:
    fig, ax = plt.subplots(figsize=(6, 4))
    
    sc.pl.scatter(
        adata,
        x="veloVI_latent_time",
        y=gene,
        color="cell_type",
        ax=ax,
        show=False
    )
    ax.set_xlabel("Latent Time")
    ax.set_ylabel(f"{gene} Expression")
```

### Driver Genes

```python
# Rank genes whose velocity differs between each group and the remaining cells
scv.tl.rank_velocity_genes(
    adata,
    vkey="veloVI_velocity",
    groupby="cell_type"
)

# Get top genes per cluster
df = scv.get_df(adata, "rank_velocity_genes/names")
print(df.head(10))
```
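The ranking amounts to a one-vs-rest differential test on velocity values. A rough sketch using a plain Welch t statistic; scVelo's gene filters and variance handling may differ, and the gene names, values, and helpers are hypothetical.

```python
import math
from statistics import fmean, variance


def welch_t(a, b):
    """Welch t statistic for two samples with unequal variances."""
    se = math.sqrt(variance(a) / len(a) + variance(b) / len(b))
    return (fmean(a) - fmean(b)) / se if se else 0.0


def rank_genes(velocity, labels, group):
    """Order genes by group-vs-rest velocity difference (hypothetical helper)."""
    scores = {}
    for gene, values in velocity.items():
        inside = [v for v, lab in zip(values, labels) if lab == group]
        outside = [v for v, lab in zip(values, labels) if lab != group]
        scores[gene] = welch_t(inside, outside)
    return sorted(scores, key=scores.get, reverse=True)


labels = ["A", "A", "B", "B"]
velocity = {"gene_a": [2.0, 2.2, 0.1, -0.1], "gene_b": [0.5, 0.4, 0.5, 0.6]}
ranking = rank_genes(velocity, labels, "A")
print(ranking)  # ['gene_a', 'gene_b']
```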

## Step 8: Uncertainty Quantification

veloVI provides uncertainty estimates:

```python
# Get velocity with uncertainty
velocity_mean, velocity_std = vae.get_velocity(
    n_samples=100,
    return_mean=True,
    return_numpy=True
)

# Store uncertainty
adata.layers["velocity_uncertainty"] = velocity_std

# Visualize uncertainty
adata.obs["mean_velocity_uncertainty"] = velocity_std.mean(axis=1)
sc.pl.umap(adata, color="mean_velocity_uncertainty")
```
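A standard deviation mixes uncertainty in speed with uncertainty in direction. To isolate direction, one option is the variance of cosine similarities between each sample and the mean vector. The sketch below assumes a list of velocity samples for one cell; `directional_variance` is hypothetical, and the model's `get_directional_uncertainty` method may compute a related summary, so check your installed version.

```python
import math
from statistics import fmean, pvariance


def directional_variance(draws):
    """Variance of cosine similarity to the mean velocity (hypothetical helper)."""
    mean = [fmean(col) for col in zip(*draws)]
    mean_norm = math.hypot(*mean)
    # Assumption: the mean and every draw have nonzero length
    sims = [
        sum(x * m for x, m in zip(d, mean)) / (math.hypot(*d) * mean_norm)
        for d in draws
    ]
    return pvariance(sims)


same_direction = directional_variance([[1.0, 0.0], [2.0, 0.0], [3.0, 0.0]])
scattered = directional_variance([[1.0, 1.0], [1.0, -1.0], [1.0, 0.0]])
print(same_direction < scattered)  # True
```

The first cell varies only in speed, so its directional variance is zero.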

## Complete Pipeline

```python
def run_velocity_analysis(
    adata,
    spliced_layer="spliced",
    unspliced_layer="unspliced",
    n_top_genes=2000,
    max_epochs=500
):
    """
    Complete RNA velocity analysis with veloVI.
    
    Parameters
    ----------
    adata : AnnData
        Data with spliced/unspliced layers
    spliced_layer : str
        Layer name for spliced counts
    unspliced_layer : str
        Layer name for unspliced counts
    n_top_genes : int
        Number of velocity genes
    max_epochs : int
        Training epochs
        
    Returns
    -------
    AnnData with velocity and model
    """
    import scvi
    import scvelo as scv
    import scanpy as sc
    
    adata = adata.copy()
    
    # Preprocessing
    scv.pp.filter_and_normalize(
        adata,
        min_shared_counts=20,
        n_top_genes=n_top_genes
    )
    
    # Compute moments (needed for some visualizations)
    scv.pp.moments(adata, n_pcs=30, n_neighbors=30)
    
    # Setup veloVI
    scvi.model.VELOVI.setup_anndata(
        adata,
        spliced_layer=spliced_layer,
        unspliced_layer=unspliced_layer
    )
    
    # Train
    model = scvi.model.VELOVI(adata)
    model.train(max_epochs=max_epochs, early_stopping=True)
    
    # Get results
    adata.obs["latent_time"] = model.get_latent_time(n_samples=25)
    adata.layers["velocity"] = model.get_velocity(n_samples=25)
    
    # Compute velocity graph for visualization
    scv.tl.velocity_graph(adata, vkey="velocity")
    
    # Compute UMAP if not present
    if "X_umap" not in adata.obsm:
        sc.pp.neighbors(adata)
        sc.tl.umap(adata)
    
    return adata, model

# Usage
adata_velocity, model = run_velocity_analysis(adata)

# Visualize
scv.pl.velocity_embedding_stream(
    adata_velocity,
    basis="umap",
    vkey="velocity",
    color="cell_type"
)

sc.pl.umap(adata_velocity, color="latent_time")
```

## Advanced: Batch-Aware Velocity

```python
# For multi-batch data, include batch in model
scvi.model.VELOVI.setup_anndata(
    adata,
    spliced_layer="spliced",
    unspliced_layer="unspliced",
    batch_key="batch"
)

model = scvi.model.VELOVI(adata)
model.train()
```

## Interpreting Results

### Good Velocity Signal

- Streamlines follow expected differentiation
- Latent time correlates with known biology
- Phase portraits show clear dynamics
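The latent-time check can be quantified when cells carry a known ordering such as collection day. A minimal Spearman correlation sketch with made-up values and hypothetical helpers; on real data, `scipy.stats.spearmanr` is the usual choice.

```python
import math
from statistics import fmean


def ranks(values):
    """1-based ranks, averaging ties (quadratic time, fine for a toy input)."""
    ordered = sorted(values)
    return [ordered.index(v) + (ordered.count(v) + 1) / 2 for v in values]


def spearman(x, y):
    """Pearson correlation of the ranks (hypothetical helper)."""
    rx, ry = ranks(x), ranks(y)
    mx, my = fmean(rx), fmean(ry)
    dx = [r - mx for r in rx]
    dy = [r - my for r in ry]
    return sum(a * b for a, b in zip(dx, dy)) / (math.hypot(*dx) * math.hypot(*dy))


# Hypothetical per-cell latent times and collection days
latent_time = [0.1, 0.2, 0.5, 0.6, 0.9, 1.0]
day = [0, 0, 3, 3, 7, 7]
rho = spearman(latent_time, day)
print(round(rho, 2))  # 0.96
```

A strongly negative value would suggest the inferred direction is reversed.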

### Poor Velocity Signal

- Random/chaotic streamlines
- No correlation with known markers
- May indicate:
  - Insufficient unspliced reads
  - Cells at steady state
  - Technical issues
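Insufficient unspliced reads can be checked directly on raw counts, before normalization. A small sketch that flags cells with a low unspliced fraction; the 5% cutoff, matrices, and helper name are assumptions, and a suitable threshold depends on the protocol. `scv.pl.proportions(adata)` gives a plotted overview.

```python
def unspliced_fraction(spliced, unspliced):
    """Per-cell unspliced / (spliced + unspliced) (hypothetical helper)."""
    fractions = []
    for s_row, u_row in zip(spliced, unspliced):
        total = sum(s_row) + sum(u_row)
        fractions.append(sum(u_row) / total if total else 0.0)
    return fractions


spliced = [[60, 20], [90, 8]]   # 2 cells x 2 genes, raw counts
unspliced = [[15, 5], [1, 1]]

fractions = unspliced_fraction(spliced, unspliced)
cutoff = 0.05  # assumed threshold, not a standard value
flagged = [i for i, f in enumerate(fractions) if f < cutoff]
print(fractions, flagged)  # [0.2, 0.02] [1]
```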

## Troubleshooting

| Issue | Cause | Solution |
|-------|-------|----------|
| No velocity signal | Low unspliced counts | Check sequencing depth, use kb-python |
| Reversed direction | Wrong root assignment | Manually set root cells |
| Noisy streamlines | Too many genes | Reduce n_top_genes |
| Memory error | Large dataset | Reduce batch_size |

## Key References

- Gayoso et al. (2023) "Deep generative modeling of transcriptional dynamics for RNA velocity analysis in single cells"
- La Manno et al. (2018) "RNA velocity of single cells"
- Bergen et al. (2020) "Generalizing RNA velocity to transient cell states through dynamical modeling"
