# Reference Mapping with scArches

This reference covers using scArches for mapping query data to pre-trained reference models without retraining from scratch.

## Overview

scArches (single-cell architecture surgery) enables:
- Mapping new data to existing reference atlases
- Extending models with new batches/studies
- Transfer learning without full retraining
- Preserving the reference latent space while integrating query data

## When to Use scArches

| Scenario | Approach |
|----------|----------|
| Map query to existing atlas | scArches query mapping |
| Extend atlas with new data | scArches model surgery |
| No pre-trained model available | Train scANVI from scratch |
| Query very different from reference | Consider retraining |

## Prerequisites

```python
import scvi
import scanpy as sc
import numpy as np

print(f"scvi-tools version: {scvi.__version__}")
```
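
If you train the reference yourself, build it with later surgery in mind. The sketch below lists `scvi.model.SCVI` constructor arguments commonly used for scArches-ready references. Treat the values as an assumed starting point and check them against your installed version; the name `arches_params` is illustrative.

```python
# Assumed starting values; verify against your scvi-tools version
arches_params = {
    "use_layer_norm": "both",   # Layer norm in both encoder and decoder
    "use_batch_norm": "none",   # No minibatch-dependent normalization statistics
    "encode_covariates": True,  # Encoder also receives the batch covariate
    "dropout_rate": 0.2,
    "n_layers": 2,
}
```

After `setup_anndata`, pass them as `scvi.model.SCVI(adata_ref, **arches_params)`, and save with `save_anndata=True` so that `.adata` is available when the model is reloaded.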

## Workflow 1: Map Query to Pre-Trained Reference

### Step 1: Load Pre-Trained Reference Model

```python
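# Load saved reference model
# The model must have been trained with scvi-tools and saved with save_anndata=True
# (otherwise pass the reference data explicitly via adata=)
reference_model = scvi.model.SCVI.load("reference_model/")

# For label transfer, load scANVI instead (see Workflow 2); the steps below use SCVI
# reference_model = scvi.model.SCANVI.load("reference_scanvi_model/")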

# Check model info
print(f"Model type: {type(reference_model)}")
print(f"Training data shape: {reference_model.adata.shape}")
```

### Step 2: Prepare Query Data

```python
# Load query data
adata_query = sc.read_h5ad("query_data.h5ad")

# CRITICAL: Match genes to reference
reference_genes = reference_model.adata.var_names
query_genes = adata_query.var_names

# Check overlap
common_genes = reference_genes.intersection(query_genes)
print(f"Reference genes: {len(reference_genes)}")
print(f"Query genes: {len(query_genes)}")
print(f"Overlap: {len(common_genes)}")

# Subset query to reference genes
adata_query = adata_query[:, reference_genes].copy()

# Handle missing genes (filled with zeros automatically by prepare_query_anndata)
```
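
The workflow assumes the query matrix holds raw counts, which is not guaranteed for a downloaded `.h5ad`. A minimal heuristic check is sketched below; `looks_like_raw_counts`, the tolerance, and the toy values are hypothetical and not part of scvi-tools.

```python
def looks_like_raw_counts(values, tol=1e-6):
    """Hypothetical helper: True if every value is a non-negative integer (within tol)."""
    return all(v >= 0 and abs(v - round(v)) <= tol for v in values)


# Toy values for illustration
toy_raw = [0.0, 3.0, 12.0, 1.0]
toy_lognorm = [0.0, 1.39, 2.56, 0.69]

print(looks_like_raw_counts(toy_raw))      # True
print(looks_like_raw_counts(toy_lognorm))  # False
```

For a sparse CSR matrix, a slice of the stored values such as `adata_query.X.data[:10000]` is usually enough to spot normalized data.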

### Step 3: Prepare Query AnnData

```python
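# Store raw counts (assumes .X is unnormalized)
# The layer name must match the one used when setting up the reference
adata_query.layers["counts"] = adata_query.X.copy()

# Align query genes to the reference (modifies adata_query in place)
# The query also needs the reference's batch_key column in .obs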
scvi.model.SCVI.prepare_query_anndata(adata_query, reference_model)
```
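
Conceptually, gene alignment drops query-only genes, reorders shared genes, and zero-fills missing ones. The sketch below illustrates that logic on plain lists; it is not the scvi-tools implementation, and `align_to_reference` and the toy data are hypothetical.

```python
def align_to_reference(rows, genes, ref_genes):
    """Hypothetical helper: reorder columns to ref_genes and zero-fill missing genes."""
    position = {gene: i for i, gene in enumerate(genes)}
    missing = [gene for gene in ref_genes if gene not in position]
    aligned = [
        [row[position[gene]] if gene in position else 0 for gene in ref_genes]
        for row in rows
    ]
    return aligned, missing


# Toy data: 2 cells x 3 genes
toy_genes = ["CD4", "GAPDH", "XIST"]
toy_ref_genes = ["GAPDH", "CD8A", "CD4"]
toy_counts = [[5, 10, 2], [0, 7, 1]]

aligned, missing = align_to_reference(toy_counts, toy_genes, toy_ref_genes)
print(aligned)  # [[10, 0, 5], [7, 0, 0]]
print(missing)  # ['CD8A']
```

The model cannot tell a zero-filled gene from a gene that was measured and not expressed, so a low overlap can degrade the mapping without raising an error.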

### Step 4: Create Query Model

```python
# Create query model from reference
# This initializes with reference weights
query_model = scvi.model.SCVI.load_query_data(
    adata_query,
    reference_model
)

# The query model inherits:
# - Reference architecture
# - Reference encoder weights (frozen by default)
# - Decoder is fine-tuned for query
```
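
The "surgery" idea can be sketched on a single weight matrix: append one input column per new batch, then update only those columns. This is a toy illustration with plain SGD and zero initialization, not the scvi-tools code; both helper functions and all values are hypothetical.

```python
def add_batch_columns(weights, n_new):
    """Hypothetical helper: append n_new zero-initialized input columns."""
    return [row + [0.0] * n_new for row in weights]


def masked_sgd_step(weights, grads, n_new, lr):
    """Hypothetical helper: update only the last n_new columns."""
    n_frozen = len(weights[0]) - n_new
    return [
        [w if j < n_frozen else w - lr * g for j, (w, g) in enumerate(zip(w_row, g_row))]
        for w_row, g_row in zip(weights, grads)
    ]


# Toy layer: 2 hidden units x (2 genes + 1 reference batch)
toy_weights = [[0.5, -0.2, 0.1], [0.3, 0.8, -0.4]]
extended = add_batch_columns(toy_weights, n_new=1)
toy_grads = [[1.0] * 4 for _ in extended]

updated = masked_sgd_step(extended, toy_grads, n_new=1, lr=0.5)
print(updated)  # [[0.5, -0.2, 0.1, -0.5], [0.3, 0.8, -0.4, -0.5]]
```

Reference cells have a 0 in the one-hot input for the new batch, so the new column does not change their output from this layer.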

### Step 5: Fine-Tune on Query

```python
# Fine-tune the query model
# This adjusts decoder weights for query-specific effects
query_model.train(
    max_epochs=200,
    plan_kwargs={
        "weight_decay": 0.0  # Less regularization for fine-tuning
    }
)

# Check training
query_model.history['elbo_train'].plot()
```
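
Weight decay matters here because a weight that is frozen by masking its gradient can still be shrunk by the optimizer. A minimal sketch of the effect, assuming plain SGD with L2 decay instead of the optimizer scvi-tools uses; `train_masked_weight` and the hyperparameters are hypothetical.

```python
def train_masked_weight(w, weight_decay, lr=0.1, steps=100):
    """Hypothetical helper: SGD on a weight whose loss gradient is masked to zero."""
    for _ in range(steps):
        loss_grad = 0.0  # Masked: the loss never updates this weight
        w -= lr * (loss_grad + weight_decay * w)  # The decay term still applies
    return w


print(train_masked_weight(1.0, weight_decay=0.0))         # 1.0
print(train_masked_weight(1.0, weight_decay=0.01) < 1.0)  # True
```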

### Step 6: Get Query Representation

```python
# Get latent representation
# Query cells are embedded in same space as reference
adata_query.obsm["X_scVI"] = query_model.get_latent_representation()

# Visualize (assumes 'cell_type' and 'batch' exist in adata_query.obs)
sc.pp.neighbors(adata_query, use_rep="X_scVI")
sc.tl.umap(adata_query)
sc.pl.umap(adata_query, color=['cell_type', 'batch'])
```

## Workflow 2: scANVI Query Mapping with Label Transfer

For transferring cell type labels from reference to query:

### Step 1: Load scANVI Reference

```python
# Reference must be a scANVI model (trained with labels)
reference_scanvi = scvi.model.SCANVI.load("scanvi_reference/")

# Check available labels
print("Reference cell types:")
print(reference_scanvi.adata.obs['cell_type'].value_counts())
```

### Step 2: Prepare and Map Query

```python
# Prepare query
adata_query.layers["counts"] = adata_query.X.copy()
adata_query = adata_query[:, reference_scanvi.adata.var_names].copy()

scvi.model.SCANVI.prepare_query_anndata(adata_query, reference_scanvi)

# Create query model
query_scanvi = scvi.model.SCANVI.load_query_data(
    adata_query,
    reference_scanvi
)

# Fine-tune
query_scanvi.train(
    max_epochs=100,
    plan_kwargs={"weight_decay": 0.0}
)
```

### Step 3: Get Predictions

```python
# Predict cell types
predictions = query_scanvi.predict()
adata_query.obs["predicted_cell_type"] = predictions

# Get prediction probabilities
soft_predictions = query_scanvi.predict(soft=True)
adata_query.obs["prediction_confidence"] = soft_predictions.max(axis=1)

# Latent representation
adata_query.obsm["X_scANVI"] = query_scanvi.get_latent_representation()

# Visualize predictions
sc.pp.neighbors(adata_query, use_rep="X_scANVI")
sc.tl.umap(adata_query)
sc.pl.umap(adata_query, color=['predicted_cell_type', 'prediction_confidence'])
```
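
The confidence score is the largest class probability per cell. The gap between the top two classes can add context when a cell sits between related types. A minimal sketch for one cell; `summarize_soft_prediction` and the probabilities are hypothetical.

```python
def summarize_soft_prediction(probs):
    """Hypothetical helper: return (label, top probability, margin over runner-up)."""
    ranked = sorted(probs.items(), key=lambda item: item[1], reverse=True)
    (label, top), (_, second) = ranked[0], ranked[1]
    return label, top, top - second


# Toy probabilities for a single cell
toy_probs = {"T cell": 0.50, "NK cell": 0.45, "B cell": 0.05}
label, top, margin = summarize_soft_prediction(toy_probs)
print(label, f"{top:.2f}", f"{margin:.2f}")  # T cell 0.50 0.05
```

The classifier can only assign labels seen in the reference, so a high probability does not rule out a novel cell type.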

### Step 4: Evaluate Predictions

```python
# Distribution of predictions
print(adata_query.obs['predicted_cell_type'].value_counts())

# Confidence statistics
print(f"Mean confidence: {adata_query.obs['prediction_confidence'].mean():.3f}")
print(f"Low confidence (<0.5): {(adata_query.obs['prediction_confidence'] < 0.5).sum()}")

# Filter low-confidence predictions
high_conf = adata_query[adata_query.obs['prediction_confidence'] >= 0.7].copy()
print(f"High confidence cells: {len(high_conf)} ({len(high_conf)/len(adata_query)*100:.1f}%)")
```
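
Instead of dropping uncertain cells, you can relabel them and check which predicted types they concentrate in. A minimal sketch reusing the 0.7 threshold; both helpers, the `"Unknown"` label, and the toy data are hypothetical.

```python
from collections import Counter


def mask_low_confidence(labels, confidence, threshold=0.7, unknown="Unknown"):
    """Hypothetical helper: replace labels below threshold with a placeholder."""
    return [lab if c >= threshold else unknown for lab, c in zip(labels, confidence)]


def low_confidence_rate(labels, confidence, threshold=0.7):
    """Hypothetical helper: fraction of below-threshold cells per predicted label."""
    total = Counter(labels)
    low = Counter(lab for lab, c in zip(labels, confidence) if c < threshold)
    return {lab: low[lab] / n for lab, n in total.items()}


# Toy predictions for 4 cells
toy_labels = ["T", "T", "B", "B"]
toy_conf = [0.95, 0.40, 0.80, 0.75]

print(mask_low_confidence(toy_labels, toy_conf))  # ['T', 'Unknown', 'B', 'B']
print(low_confidence_rate(toy_labels, toy_conf))  # {'T': 0.5, 'B': 0.0}
```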

## Workflow 3: Model Surgery (Extending Reference)

Extend an existing reference model with new data:

### Step 1: Freeze Reference Layers

```python
# Load reference model
reference_model = scvi.model.SCVI.load("reference_model/")

# Get reference representation (before surgery)
adata_ref = reference_model.adata
adata_ref.obsm["X_scVI_before"] = reference_model.get_latent_representation()
```

### Step 2: Prepare Combined Data

```python
# Add batch information
adata_ref.obs["dataset"] = "reference"
adata_query.obs["dataset"] = "query"

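# Combine (needed only for Option B in Step 3); the default inner join keeps shared genes
adata_combined = sc.concat([adata_ref, adata_query])

# Assumes .X holds raw counts in both objects
# Skip this line if both already carry a "counts" layer
adata_combined.layers["counts"] = adata_combined.X.copy()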
```

### Step 3: Surgery Approach

```python
# Option A: Use load_query_data (recommended)
scvi.model.SCVI.prepare_query_anndata(adata_query, reference_model)
extended_model = scvi.model.SCVI.load_query_data(adata_query, reference_model)
extended_model.train(max_epochs=200)

# Option B: Retrain with combined data (if query is large)
# This doesn't preserve reference exactly but may give better results
scvi.model.SCVI.setup_anndata(
    adata_combined,
    layer="counts",
    batch_key="dataset"
)
new_model = scvi.model.SCVI(adata_combined, n_latent=30)
new_model.train(max_epochs=200)
```
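
The `X_scVI_before` embedding lets you check that Option A preserved the reference. One simple check is the largest element-wise change between the two embeddings; `max_abs_drift` and the toy coordinates below are hypothetical.

```python
def max_abs_drift(before, after):
    """Hypothetical helper: largest absolute change between two cell x latent matrices."""
    if len(before) != len(after):
        raise ValueError("Embeddings must cover the same cells")
    return max(
        abs(a - b)
        for row_before, row_after in zip(before, after)
        for b, a in zip(row_before, row_after)
    )


# Toy embeddings: 2 cells x 2 latent dimensions
toy_before = [[0.5, -1.0], [2.0, 0.25]]
toy_shifted = [[0.5, -1.0], [1.5, 0.25]]

print(max_abs_drift(toy_before, toy_before))   # 0.0
print(max_abs_drift(toy_before, toy_shifted))  # 0.5
```

Compare `adata_ref.obsm["X_scVI_before"]` with `extended_model.get_latent_representation(adata_ref)`; a value near zero suggests the reference space was kept. The check is not meaningful for Option B, which learns a new latent space.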

## Joint Visualization

Visualize reference and query together:

```python
# Get latent representations
adata_ref.obsm["X_scVI"] = reference_model.get_latent_representation()
adata_query.obsm["X_scVI"] = query_model.get_latent_representation()

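# Combine for visualization
# The default inner join keeps only .obs columns present in both objects,
# so "cell_type" and "batch" must exist in both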
adata_ref.obs["source"] = "reference"
adata_query.obs["source"] = "query"
adata_combined = sc.concat([adata_ref, adata_query])

# Compute joint UMAP
sc.pp.neighbors(adata_combined, use_rep="X_scVI")
sc.tl.umap(adata_combined)

# Visualize
import matplotlib.pyplot as plt
fig, axes = plt.subplots(1, 3, figsize=(15, 4))

sc.pl.umap(adata_combined, color="source", ax=axes[0], show=False, title="Source")
sc.pl.umap(adata_combined, color="cell_type", ax=axes[1], show=False, title="Cell Type")
sc.pl.umap(adata_combined, color="batch", ax=axes[2], show=False, title="Batch")

plt.tight_layout()
plt.show()
```
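
UMAP overlap is only a visual cue. To quantify it, you can compute the fraction of each query cell's nearest neighbors in latent space that come from the reference. The brute-force sketch below suits small subsamples only; `reference_neighbor_fraction`, `k`, and the toy points are hypothetical.

```python
import math


def reference_neighbor_fraction(points, sources, k):
    """Hypothetical helper: per query cell, share of its k nearest neighbors from the reference."""
    fractions = []
    for i, p in enumerate(points):
        if sources[i] != "query":
            continue
        # Sort all other cells by Euclidean distance to p
        others = sorted((math.dist(p, q), j) for j, q in enumerate(points) if j != i)
        n_ref = sum(sources[j] == "reference" for _, j in others[:k])
        fractions.append(n_ref / k)
    return fractions


# Toy latent space: one query cell near the reference, three far away
toy_points = [(0, 0), (0, 1), (1, 0), (0.2, 0.2), (10, 10), (10, 11), (11, 10)]
toy_sources = ["reference"] * 3 + ["query"] * 4

print(reference_neighbor_fraction(toy_points, toy_sources, k=2))  # [1.0, 0.0, 0.0, 0.0]
```

Clusters of query cells with values near zero may be novel populations or uncorrected batch effects. The expected value also depends on the relative sizes of the reference and query.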

## Using Public Atlas Models

### From HuggingFace Model Hub

```python
from huggingface_hub import hf_hub_download

# Download model files
model_dir = hf_hub_download(
    repo_id="scvi-tools/model-name",  # Replace with actual repo
    filename="model.pt",
    local_dir="./downloaded_model/"
)

# Load model
atlas_model = scvi.model.SCANVI.load(model_dir)
```

### From CellxGene

```python
# Many CellxGene datasets provide pre-trained models
# Check dataset documentation for model availability
# https://cellxgene.cziscience.com/

# Example workflow:
# 1. Download reference dataset and model
# 2. Load model: model = scvi.model.SCANVI.load("cellxgene_model/")
# 3. Map your query data using steps above
```

## Complete Pipeline

```python
def map_query_to_reference(
    adata_query,
    reference_model_path,
    model_type="scanvi",
    max_epochs=100,
    confidence_threshold=0.5
):
    """
    Map query data to pre-trained reference model.

    Parameters
    ----------
    adata_query : AnnData
        Query data with raw counts
    reference_model_path : str
        Path to saved reference model
    model_type : str
        "scvi" or "scanvi"
    max_epochs : int
        Fine-tuning epochs
    confidence_threshold : float
        Minimum prediction confidence (for scANVI)

    Returns
    -------
    Mapped AnnData with predictions (if scANVI)
    """
    import scvi

    # Load reference
    if model_type == "scanvi":
        reference_model = scvi.model.SCANVI.load(reference_model_path)
        ModelClass = scvi.model.SCANVI
    else:
        reference_model = scvi.model.SCVI.load(reference_model_path)
        ModelClass = scvi.model.SCVI

    # Prepare query
    adata_query = adata_query.copy()
    adata_query = adata_query[:, reference_model.adata.var_names].copy()
    adata_query.layers["counts"] = adata_query.X.copy()

    # Map query
    ModelClass.prepare_query_anndata(adata_query, reference_model)
    query_model = ModelClass.load_query_data(adata_query, reference_model)

    # Fine-tune
    query_model.train(
        max_epochs=max_epochs,
        plan_kwargs={"weight_decay": 0.0}
    )

    # Get results
    rep_key = "X_scANVI" if model_type == "scanvi" else "X_scVI"
    adata_query.obsm[rep_key] = query_model.get_latent_representation()

    if model_type == "scanvi":
        adata_query.obs["predicted_cell_type"] = query_model.predict()
        soft = query_model.predict(soft=True)
        adata_query.obs["prediction_confidence"] = soft.max(axis=1)
        adata_query.obs["confident"] = adata_query.obs["prediction_confidence"] >= confidence_threshold

    # Compute UMAP
    sc.pp.neighbors(adata_query, use_rep=rep_key)
    sc.tl.umap(adata_query)

    return adata_query, query_model


# Usage
adata_mapped, model = map_query_to_reference(
    adata_query,
    "reference_scanvi_model/",
    model_type="scanvi"
)

# Visualize
sc.pl.umap(adata_mapped, color=['predicted_cell_type', 'prediction_confidence'])
```

## Troubleshooting

| Issue | Cause | Solution |
|-------|-------|----------|
| Gene mismatch | Different gene naming | Convert gene IDs (Ensembl ↔ Symbol) |
| Many low-confidence predictions | Query has cell types absent from the reference | Manually annotate low-confidence cells |
| Poor mapping | Query too different from reference | Consider retraining with combined data |
| Memory error | Large query | Reduce `batch_size` or process the query in chunks |
| Version mismatch | Different scvi-tools version | Use same version as reference training |
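
For the gene mismatch case, version suffixes and duplicate symbols are common pitfalls. A minimal sketch of Ensembl-to-symbol renaming, assuming you already have an ID-to-symbol lookup; `ensembl_to_symbol` and the placeholder IDs are hypothetical.

```python
def ensembl_to_symbol(gene_ids, id_to_symbol):
    """Hypothetical helper: map IDs to symbols, skipping unmapped IDs and repeated symbols."""
    renamed, seen = {}, set()
    for gene_id in gene_ids:
        symbol = id_to_symbol.get(gene_id.split(".")[0])  # Strip version suffix
        if symbol is not None and symbol not in seen:
            renamed[gene_id] = symbol
            seen.add(symbol)
    return renamed


# Placeholder IDs, not real Ensembl identifiers
toy_lookup = {"ENSG_A": "GENE1", "ENSG_B": "GENE2", "ENSG_C": "GENE1"}
toy_ids = ["ENSG_A.3", "ENSG_B.1", "ENSG_C.2", "ENSG_D.1"]

renamed = ensembl_to_symbol(toy_ids, toy_lookup)
print(renamed)  # {'ENSG_A.3': 'GENE1', 'ENSG_B.1': 'GENE2'}
```

Subset with `adata_query[:, list(renamed)].copy()`, then assign `list(renamed.values())` to `var_names` before calling `prepare_query_anndata`. Keeping the first duplicate is a simplification; summing counts across duplicates is an alternative.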

## Key References

- Lotfollahi et al. (2022) "Mapping single-cell data to reference atlases by transfer learning"
- Xu et al. (2021) "Probabilistic harmonization and annotation of single-cell transcriptomics data with deep generative models"
