# scRNA-seq Integration with scVI and scANVI

This reference covers batch correction and dataset integration using scVI (unsupervised) and scANVI (semi-supervised with cell type labels).

## Overview

Single-cell datasets often have batch effects from:
- Different donors/patients
- Different experimental batches
- Different technologies (10x v2 vs v3)
- Different studies

scVI and scANVI learn a shared latent space that reduces batch effects while preserving biological variation.

## When to Use Which Model

| Model | Use When | Labels Needed |
|-------|----------|---------------|
| **scVI** | No labels available, exploratory analysis | No |
| **scANVI** | Partial or full labels available, want better preservation of cell type structure | Yes (partial OK) |

## scVI Integration Workflow

### Step 1: Prepare Data

```python
import scvi
import scanpy as sc

# Load datasets
adata1 = sc.read_h5ad("dataset1.h5ad")
adata2 = sc.read_h5ad("dataset2.h5ad")

# Add batch annotation
adata1.obs["batch"] = "batch1"
adata2.obs["batch"] = "batch2"

# Concatenate
adata = sc.concat([adata1, adata2], label="batch")

# Ensure we have raw counts
# If data is normalized, recover from .raw
if hasattr(adata, 'raw') and adata.raw is not None:
    adata = adata.raw.to_adata()

# Store counts
adata.layers["counts"] = adata.X.copy()
```
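
Because scVI models raw counts, it is worth confirming that the `counts` layer really holds them. The sketch below is a simple heuristic (non-negative whole numbers), not a scanpy or scvi-tools function; `looks_like_counts`, the tolerance, and the toy matrix are hypothetical.

```python
import numpy as np


def looks_like_counts(values, tol=1e-6):
    """Hypothetical helper: True if all values are non-negative whole numbers."""
    values = np.asarray(values, dtype=float)
    non_negative = np.all(values >= 0)
    # tol is an assumed tolerance for counts stored as floats
    whole = np.all(np.abs(values - np.round(values)) < tol)
    return bool(non_negative and whole)


# Toy matrix (cells x genes), for illustration only
counts = np.array([[0, 3, 1], [5, 0, 2]])
print(looks_like_counts(counts))            # True
print(looks_like_counts(np.log1p(counts)))  # False
```

For a sparse layer, pass the stored non-zero values (`adata.layers["counts"].data`) rather than densifying the matrix.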

### Step 2: HVG Selection Across Batches

```python
# Select HVGs within each batch, then combine
# (seurat_v3 expects raw counts and requires the scikit-misc package)
sc.pp.highly_variable_genes(
    adata,
    n_top_genes=2000,
    flavor="seurat_v3",
    batch_key="batch",
    layer="counts"
)

# Subset to HVGs
adata = adata[:, adata.var["highly_variable"]].copy()
```

### Step 3: Setup and Train scVI

```python
# Register data with scVI
scvi.model.SCVI.setup_anndata(
    adata,
    layer="counts",
    batch_key="batch"
)

# Create model
model = scvi.model.SCVI(
    adata,
    n_latent=30,          # Latent dimensions
    n_layers=2,           # Encoder/decoder depth
    gene_likelihood="nb"  # negative binomial (or "zinb")
)

# Train
model.train(
    max_epochs=200,
    early_stopping=True,
    early_stopping_patience=10,
    batch_size=128
)

# Plot training history
model.history["elbo_train"].plot()
```
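
To see what the `gene_likelihood` choice changes, compare the probability of a zero count under each option. This is a minimal sketch using the textbook mean/inverse-dispersion form of the negative binomial; the function names and the values of `mu`, `theta`, and `pi` are illustrative assumptions, not model output.

```python
def nb_zero_prob(mu, theta):
    """P(x = 0) for a negative binomial with mean mu, inverse dispersion theta."""
    return (theta / (theta + mu)) ** theta


def zinb_zero_prob(mu, theta, pi):
    """P(x = 0) for ZINB: an extra zero with probability pi, otherwise an NB draw."""
    return pi + (1 - pi) * nb_zero_prob(mu, theta)


# Assumed example values, chosen for easy arithmetic
mu, theta, pi = 2.0, 1.0, 0.25
print(round(nb_zero_prob(mu, theta), 3))        # 0.333
print(round(zinb_zero_prob(mu, theta, pi), 3))  # 0.5
```

The NB already produces many zeros when `theta` is small, so `"zinb"` only adds something when zeros exceed what the NB term can explain.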

### Step 4: Get Integrated Representation

```python
# Get latent representation
adata.obsm["X_scVI"] = model.get_latent_representation()

# Use for clustering and visualization
sc.pp.neighbors(adata, use_rep="X_scVI", n_neighbors=15)
sc.tl.umap(adata)
sc.tl.leiden(adata, resolution=1.0)

# Visualize integration
sc.pl.umap(adata, color=["batch", "leiden"], ncols=2)
```
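
A UMAP can hide clusters made up of a single batch, so a per-cluster table is a useful complement. A minimal sketch, assuming `leiden` and `batch` columns as above; `batch_composition`, the toy `obs` table, and the 0.9 cutoff are hypothetical.

```python
import pandas as pd


def batch_composition(clusters, batches):
    """Hypothetical helper: fraction of each cluster contributed by each batch."""
    return pd.crosstab(clusters, batches, normalize="index")


# Toy stand-in for adata.obs
obs = pd.DataFrame({
    "leiden": ["0", "0", "0", "0", "1", "1"],
    "batch": ["batch1", "batch2", "batch1", "batch2", "batch1", "batch1"],
})

composition = batch_composition(obs["leiden"], obs["batch"])

# Flag clusters where one batch exceeds an assumed 90% share
dominated = composition.index[composition.max(axis=1) > 0.9].tolist()
print(dominated)  # ['1']
```

A flagged cluster may reflect residual batch effect or a cell type present in only one batch, so check its markers before changing the model.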

### Step 5: Save Model

```python
# Save model for later use
model.save("scvi_model/")

# Load model
model = scvi.model.SCVI.load("scvi_model/", adata=adata)
```
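
The `adata` passed to `load` should have the same genes, in the same order, as the data used for training. One way to check this, assuming you kept a copy of `adata.var_names` from training time, is sketched below; `compare_genes` and the gene lists are hypothetical.

```python
def compare_genes(trained, current):
    """Hypothetical helper: report differences between two gene lists."""
    trained, current = list(trained), list(current)
    trained_set, current_set = set(trained), set(current)
    return {
        "missing": [g for g in trained if g not in current_set],
        "extra": [g for g in current if g not in trained_set],
        "same_order": trained == current,
    }


# Toy gene lists, for illustration only
report = compare_genes(["CD3D", "MS4A1", "LYZ"], ["MS4A1", "CD3D", "NKG7"])
print(report)  # {'missing': ['LYZ'], 'extra': ['NKG7'], 'same_order': False}
```

If nothing is missing, subsetting `adata` to the saved gene list restores the training order.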

## scANVI Integration Workflow

scANVI extends scVI with cell type labels, which helps preserve cell type structure in the latent space and lets the model predict labels for unlabeled cells.

### Step 1: Prepare Data with Labels

```python
# Labels should be in adata.obs
# Use "Unknown" for unlabeled cells
print(adata.obs["cell_type"].value_counts())

# For partially labeled data
# Mark unlabeled cells
adata.obs["cell_type_scanvi"] = adata.obs["cell_type"].copy()
# adata.obs.loc[unlabeled_mask, "cell_type_scanvi"] = "Unknown"
```
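
How `unlabeled_mask` is built depends on the dataset. A minimal sketch, assuming unlabeled cells appear either as missing values or as placeholder strings; `build_unlabeled_mask`, the placeholder list, and the toy labels are hypothetical.

```python
import pandas as pd


def build_unlabeled_mask(labels, placeholders=("", "unknown", "unassigned")):
    """Hypothetical helper: True where a label is missing or a placeholder."""
    labels = pd.Series(labels).astype(object)
    # Compare case-insensitively; the placeholder strings are assumptions
    normalized = labels.fillna("").astype(str).str.strip().str.lower()
    return labels.isna() | normalized.isin(placeholders)


# Toy stand-in for adata.obs["cell_type"]
cell_type = pd.Series(["T cells", None, "unassigned", "B cells"], dtype="category")

unlabeled_mask = build_unlabeled_mask(cell_type)
cell_type_scanvi = cell_type.astype(object).mask(unlabeled_mask, "Unknown")
print(cell_type_scanvi.tolist())  # ['T cells', 'Unknown', 'Unknown', 'B cells']
```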

### Step 2: Option A - Train scANVI from Scratch

```python
# Setup for scANVI
scvi.model.SCANVI.setup_anndata(
    adata,
    layer="counts",
    batch_key="batch",
    labels_key="cell_type"
)

# Create model
scanvi_model = scvi.model.SCANVI(
    adata,
    n_latent=30,
    n_layers=2
)

# Train
scanvi_model.train(max_epochs=200)
```

### Step 2: Option B - Initialize scANVI from scVI (Recommended)

```python
# First train scVI
scvi.model.SCVI.setup_anndata(adata, layer="counts", batch_key="batch")
scvi_model = scvi.model.SCVI(adata, n_latent=30)
scvi_model.train(max_epochs=200)

# Initialize scANVI from scVI
scanvi_model = scvi.model.SCANVI.from_scvi_model(
    scvi_model,
    labels_key="cell_type",
    unlabeled_category="Unknown"  # For partially labeled data
)

# Fine-tune scANVI (fewer epochs needed)
scanvi_model.train(max_epochs=50)
```

### Step 3: Get Results

```python
# Latent representation
adata.obsm["X_scANVI"] = scanvi_model.get_latent_representation()

# Predicted labels for all cells (including unlabeled ones)
predictions = scanvi_model.predict()
adata.obs["predicted_cell_type"] = predictions

# Prediction probabilities
soft_predictions = scanvi_model.predict(soft=True)

# Visualization
sc.pp.neighbors(adata, use_rep="X_scANVI")
sc.tl.umap(adata)
sc.pl.umap(adata, color=["batch", "cell_type", "predicted_cell_type"])
```
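
The soft predictions can be used to keep only confident calls. A minimal sketch, assuming `soft_predictions` is a cells-by-labels DataFrame of probabilities; `confident_labels`, the 0.8 threshold, and the toy values are hypothetical.

```python
import pandas as pd


def confident_labels(probs, threshold=0.8, fallback="Unknown"):
    """Hypothetical helper: top label per cell, or fallback if below threshold."""
    best = probs.idxmax(axis=1)
    return best.where(probs.max(axis=1) >= threshold, fallback)


# Toy stand-in for soft_predictions (rows sum to 1)
probs = pd.DataFrame({
    "T cells": [0.95, 0.55, 0.10],
    "B cells": [0.05, 0.45, 0.90],
})

labels = confident_labels(probs)
print(labels.tolist())  # ['T cells', 'Unknown', 'B cells']
```

Classifier probabilities are not necessarily calibrated, so treat the threshold as something to tune per dataset.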

## Comparing Integration Quality

### Visual Assessment

```python
import matplotlib.pyplot as plt

fig, axes = plt.subplots(1, 3, figsize=(15, 4))

# Before integration (on PCA)
sc.pp.pca(adata)
sc.pl.pca(adata, color="batch", ax=axes[0], title="Before (PCA)", show=False)

# After scVI
sc.pp.neighbors(adata, use_rep="X_scVI")
sc.tl.umap(adata)
sc.pl.umap(adata, color="batch", ax=axes[1], title="After scVI", show=False)

# After scANVI
sc.pp.neighbors(adata, use_rep="X_scANVI")
sc.tl.umap(adata)
sc.pl.umap(adata, color="batch", ax=axes[2], title="After scANVI", show=False)

plt.tight_layout()
```

### Quantitative Metrics (scib)

```python
# pip install scib-metrics

from scib_metrics.benchmark import Benchmarker

bm = Benchmarker(
    adata,
    batch_key="batch",
    label_key="cell_type",
    embedding_obsm_keys=["X_pca", "X_scVI", "X_scANVI"]
)

bm.benchmark()
bm.plot_results_table()
```
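
For intuition about what batch-mixing metrics measure, the sketch below computes the entropy of batch labels among each cell's nearest neighbors. It is a simplified stand-in, not one of the scib-metrics implementations; `batch_mixing_entropy`, `k`, and the simulated embeddings are assumptions.

```python
import numpy as np


def batch_mixing_entropy(embedding, batches, k=15):
    """Hypothetical helper: mean kNN batch entropy, scaled to [0, 1].

    Assumes at least two batches and more than k cells.
    """
    embedding = np.asarray(embedding, dtype=float)
    labels, codes = np.unique(batches, return_inverse=True)

    # Brute-force pairwise distances; exclude each cell from its own neighbors
    dist = np.linalg.norm(embedding[:, None, :] - embedding[None, :, :], axis=-1)
    np.fill_diagonal(dist, np.inf)
    neighbors = np.argsort(dist, axis=1)[:, :k]

    entropies = []
    for row in codes[neighbors]:
        p = np.bincount(row, minlength=len(labels)) / k
        p = p[p > 0]
        entropies.append(-(p * np.log(p)).sum())

    # Divide by the maximum possible entropy, log(number of batches)
    return float(np.mean(entropies) / np.log(len(labels)))


# Simulated 2D embeddings: one mixed, one with batch2 shifted far away
rng = np.random.default_rng(0)
batches = np.repeat(["batch1", "batch2"], 50)
mixed = rng.normal(size=(100, 2))
separated = mixed + np.where(batches == "batch2", 50.0, 0.0)[:, None]

print(batch_mixing_entropy(mixed, batches))
print(batch_mixing_entropy(separated, batches))
```

Values near 1 indicate well-mixed neighborhoods and values near 0 indicate separated batches. The distance matrix grows quadratically with cell number, so subsample before applying this to a real embedding such as `X_scVI`. Mixing alone also rewards over-correction, so read it together with a measure of biological conservation.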

## Differential Expression

scVI provides differential expression that accounts for batch effects:

```python
# DE between groups
de_results = model.differential_expression(
    groupby="cell_type",
    group1="T cells",
    group2="B cells"
)

# Filter significant
de_sig = de_results[
    (de_results["is_de_fdr_0.05"] == True) &
    (abs(de_results["lfc_mean"]) > 1)
]

print(de_sig.head(20))
```
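
To rank genes by direction, split the significant set on the sign of `lfc_mean`. A minimal sketch, assuming positive values mean higher expression in `group1`; `split_de` is a hypothetical helper and the table holds made-up values, not model output.

```python
import pandas as pd


def split_de(de, lfc_cutoff=1.0):
    """Hypothetical helper: significant genes up in group1 and up in group2."""
    sig = de[de["is_de_fdr_0.05"]]
    up = sig[sig["lfc_mean"] > lfc_cutoff].sort_values("lfc_mean", ascending=False)
    down = sig[sig["lfc_mean"] < -lfc_cutoff].sort_values("lfc_mean")
    return up, down


# Made-up stand-in for de_results
toy_de = pd.DataFrame(
    {
        "lfc_mean": [1.5, 3.0, -2.5, 0.4, 4.0],
        "is_de_fdr_0.05": [True, True, True, True, False],
    },
    index=["gene_a", "gene_b", "gene_c", "gene_d", "gene_e"],
)

up, down = split_de(toy_de)
print(up.index.tolist())    # ['gene_b', 'gene_a']
print(down.index.tolist())  # ['gene_c']
```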

## Advanced: Multiple Categorical Covariates

```python
# Include additional covariates beyond batch
scvi.model.SCVI.setup_anndata(
    adata,
    layer="counts",
    batch_key="batch",
    categorical_covariate_keys=["donor", "technology"]
)

model = scvi.model.SCVI(adata, n_latent=30)
model.train()
```
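
A covariate that is fully determined by `batch` carries no information beyond it. The sketch below is one way to spot this before adding a covariate; `is_determined_by` and the toy `obs` table are hypothetical.

```python
import pandas as pd


def is_determined_by(obs, covariate, other):
    """Hypothetical helper: True if each level of `other` has one `covariate` value."""
    n_levels = obs.groupby(other, observed=True)[covariate].nunique()
    return bool((n_levels == 1).all())


# Toy stand-in for adata.obs
obs = pd.DataFrame({
    "batch": ["batch1", "batch1", "batch2", "batch2"],
    "donor": ["d1", "d2", "d1", "d2"],
    "technology": ["v2", "v2", "v3", "v3"],
})

print(is_determined_by(obs, "technology", "batch"))  # True
print(is_determined_by(obs, "donor", "batch"))       # False
```

In this toy table `technology` is redundant with `batch`, while `donor` varies within batches and adds information.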

## Training Tips

### For Large Datasets (>100k cells)

```python
model.train(
    max_epochs=100,      # Fewer epochs needed
    batch_size=256,      # Larger batches
    train_size=0.9,      # 90% train, 10% validation
    early_stopping=True
)
```
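
Larger datasets need fewer epochs because each epoch contains more gradient steps. A minimal sketch of an inverse-scaling rule follows; `suggest_max_epochs` is hypothetical, and the constants (a 400-epoch cap that starts decaying at 20,000 cells) are assumptions to check against the default in your scvi-tools version.

```python
def suggest_max_epochs(n_cells, cap=400, decay_at=20_000):
    """Hypothetical helper: epochs scale inversely with cell count above decay_at."""
    # cap and decay_at are assumed constants
    epochs = round(decay_at / n_cells * cap)
    return max(1, min(epochs, cap))


print(suggest_max_epochs(5_000))    # 400
print(suggest_max_epochs(100_000))  # 80
print(suggest_max_epochs(500_000))  # 16
```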

### For Small Datasets (<10k cells)

```python
model = scvi.model.SCVI(
    adata,
    n_latent=10,         # Smaller latent space
    n_layers=1,          # Simpler model
    dropout_rate=0.2     # More regularization
)

model.train(
    max_epochs=400,
    batch_size=64
)
```

### Monitoring Training

```python
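# Check training curves
# "elbo_validation" is only recorded when validation runs during training,
# e.g. with early_stopping=True or check_val_every_n_epoch=1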
import matplotlib.pyplot as plt

fig, ax = plt.subplots()
ax.plot(model.history["elbo_train"], label="Train")
ax.plot(model.history["elbo_validation"], label="Validation")
ax.set_xlabel("Epoch")
ax.set_ylabel("ELBO")
ax.legend()

# Both curves should plateau; validation rising while train keeps falling suggests overfitting
```
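
The same check can be done numerically. A minimal sketch, assuming lower logged values are better and validation ran every epoch; `summarize_validation`, `patience`, and the toy curve are hypothetical.

```python
def summarize_validation(values, patience=10):
    """Hypothetical helper: (best epoch, whether it has stalled for `patience` epochs)."""
    values = list(values)
    best_epoch = min(range(len(values)), key=values.__getitem__)
    epochs_since_best = len(values) - 1 - best_epoch
    return best_epoch, epochs_since_best >= patience


# Made-up validation curve that bottoms out at epoch 3, then rises
curve = [120.0, 110.0, 105.0, 104.0, 106.0, 108.0, 111.0]
print(summarize_validation(curve, patience=3))  # (3, True)
```

For a trained model, pass `model.history["elbo_validation"].to_numpy().ravel()`.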

## Complete Pipeline

```python
def integrate_datasets(
    adatas,
    batch_key="batch",
    labels_key=None,
    n_top_genes=2000,
    n_latent=30
):
    """
    Integrate multiple scRNA-seq datasets.
    
    Parameters
    ----------
    adatas : dict
        Dictionary of {batch_name: AnnData}
    batch_key : str
        Key for batch annotation
    labels_key : str, optional
        Key for cell type labels (uses scANVI if provided)
    n_top_genes : int
        Number of HVGs
    n_latent : int
        Latent dimensions
        
    Returns
    -------
    tuple
        (AnnData with integrated representation, trained model)
    """
    import scvi
    import scanpy as sc
    
    # Add batch labels and concatenate
    for batch_name, adata in adatas.items():
        adata.obs[batch_key] = batch_name
    
    adata = sc.concat(list(adatas.values()), label=batch_key)
    
    # Store counts (assumes .X holds raw counts)
    adata.layers["counts"] = adata.X.copy()
    
    # HVG selection
    sc.pp.highly_variable_genes(
        adata,
        n_top_genes=n_top_genes,
        flavor="seurat_v3",
        batch_key=batch_key,
        layer="counts"
    )
    adata = adata[:, adata.var["highly_variable"]].copy()
    
    # Train model
    if labels_key and labels_key in adata.obs.columns:
        # Use scANVI
        scvi.model.SCVI.setup_anndata(adata, layer="counts", batch_key=batch_key)
        scvi_model = scvi.model.SCVI(adata, n_latent=n_latent)
        scvi_model.train(max_epochs=200)
        
        model = scvi.model.SCANVI.from_scvi_model(
            scvi_model,
            labels_key=labels_key,
            unlabeled_category="Unknown"
        )
        model.train(max_epochs=50)
        rep_key = "X_scANVI"
    else:
        # Use scVI
        scvi.model.SCVI.setup_anndata(adata, layer="counts", batch_key=batch_key)
        model = scvi.model.SCVI(adata, n_latent=n_latent)
        model.train(max_epochs=200)
        rep_key = "X_scVI"
    
    # Add representation
    adata.obsm[rep_key] = model.get_latent_representation()
    
    # Compute neighbors and UMAP
    sc.pp.neighbors(adata, use_rep=rep_key)
    sc.tl.umap(adata)
    sc.tl.leiden(adata)
    
    return adata, model

# Usage
import scanpy as sc

adatas = {
    "study1": sc.read_h5ad("study1.h5ad"),
    "study2": sc.read_h5ad("study2.h5ad"),
    "study3": sc.read_h5ad("study3.h5ad")
}

adata_integrated, model = integrate_datasets(
    adatas,
    labels_key="cell_type"
)

sc.pl.umap(adata_integrated, color=["batch", "leiden", "cell_type"])
```

## Troubleshooting

| Issue | Cause | Solution |
|-------|-------|----------|
| Batches not mixing | Too few shared genes | Use more HVGs, check gene overlap |
| Over-correction | Biological variation removed | Use scANVI with labels |
| Training diverges | Learning rate too high | Reduce lr, increase batch_size |
| NaN loss | Bad data | Check for all-zero cells/genes |
| Memory error | Too many cells | Reduce batch_size, use GPU |
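
The gene-overlap and all-zero checks from the table can be run before training. A minimal sketch on dense toy data; `shared_genes`, `find_all_zero`, and the inputs are hypothetical.

```python
import numpy as np


def shared_genes(gene_lists):
    """Hypothetical helper: genes present in every dataset, sorted."""
    return sorted(set.intersection(*(set(genes) for genes in gene_lists)))


def find_all_zero(counts):
    """Hypothetical helper: indices of all-zero cells (rows) and genes (columns)."""
    # ravel() flattens the 2D sums that scipy sparse matrices return
    per_cell = np.asarray(counts.sum(axis=1)).ravel()
    per_gene = np.asarray(counts.sum(axis=0)).ravel()
    return np.flatnonzero(per_cell == 0).tolist(), np.flatnonzero(per_gene == 0).tolist()


# Toy inputs, for illustration only
print(shared_genes([["CD3D", "LYZ", "MS4A1"], ["LYZ", "CD3D"]]))  # ['CD3D', 'LYZ']

toy_counts = np.array([[1, 0, 2], [0, 0, 0], [3, 0, 1]])
print(find_all_zero(toy_counts))  # ([1], [1])
```

Run the all-zero check after HVG subsetting as well, since a cell can lose all of its counts at that step.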
