# Spatial Transcriptomics Analysis

This reference covers spatial transcriptomics analysis using scvi-tools methods: DestVI for deconvolution and resolVI for building spatial models.

## Overview

Spatial transcriptomics technologies like Visium capture gene expression at defined spatial locations, but many platforms have multi-cellular resolution, meaning each spot mixes transcripts from several cells. scvi-tools provides two main approaches:

- **DestVI**: Deconvolution - estimates cell type proportions at each spot using a single-cell reference
- **resolVI**: Builds a spatial model that learns gene expression patterns accounting for spatial context

## Available Methods in scvi-tools

| Method | Description | Use Case |
|--------|-------------|----------|
| **DestVI** | Variational inference for deconvolution | Estimate cell type proportions per spot |
| **resolVI** | Spatial gene expression model | Learn spatially-aware representations |
| **CondSCVI** | Reference model for DestVI | Required for DestVI workflow |

## Prerequisites

```python
import scvi
import scanpy as sc
import squidpy as sq
import numpy as np

# Report the installed scvi-tools release
version_message = f"scvi-tools version: {scvi.__version__}"
print(version_message)
```

---

## Part 1: DestVI Deconvolution

### Step 1: Load Spatial Data

```python
# Load Visium data
adata_spatial = sc.read_visium("spaceranger_output/")

# Gene symbols from Space Ranger can be duplicated; subsetting by gene name
# requires unique var_names
adata_spatial.var_names_make_unique()

# Check structure
print(f"Spots: {adata_spatial.n_obs}")
print(f"Genes: {adata_spatial.n_vars}")
print(f"Spatial coordinates: {adata_spatial.obsm['spatial'].shape}")

# Basic QC: keep spots with more than 200 detected genes
sc.pp.calculate_qc_metrics(adata_spatial, inplace=True)
adata_spatial = adata_spatial[adata_spatial.obs['n_genes_by_counts'] > 200].copy()

# Store counts in a dedicated layer for model setup
adata_spatial.layers["counts"] = adata_spatial.X.copy()
```

### Step 2: Load Single-Cell Reference

```python
# The reference must provide:
# - Raw counts
# - Cell type annotations (obs['cell_type'])
reference_path = "reference_scrna.h5ad"
adata_sc = sc.read_h5ad(reference_path)

# Summarize reference size and cell type composition
for summary_item in (
    f"Reference cells: {adata_sc.n_obs}",
    f"Cell types: {adata_sc.obs['cell_type'].nunique()}",
    adata_sc.obs['cell_type'].value_counts(),
):
    print(summary_item)

# Copy X into the "counts" layer
reference_counts = adata_sc.X.copy()
adata_sc.layers["counts"] = reference_counts
```

### Step 3: Prepare Data

```python
# DestVI requires gene overlap between reference and spatial
common_genes = adata_sc.var_names.intersection(adata_spatial.var_names)
print(f"Common genes: {len(common_genes)}")

# Fail early rather than continuing with zero-gene objects
if common_genes.empty:
    raise ValueError(
        "No genes shared between reference and spatial data; "
        "check gene naming (Ensembl IDs vs. symbols)."
    )

# Subset both objects to the same genes in the same order
adata_sc = adata_sc[:, common_genes].copy()
adata_spatial = adata_spatial[:, common_genes].copy()
```

### Step 4: Train Reference Model (CondSCVI)

```python
# Register the counts layer and cell type labels of the reference
CondSCVI = scvi.model.CondSCVI
CondSCVI.setup_anndata(adata_sc, layer="counts", labels_key="cell_type")

# Fit conditional scVI with a 20-dimensional latent space
sc_model = CondSCVI(adata_sc, n_latent=20)
sc_model.train(max_epochs=200)

# Plot the training ELBO curve
elbo_curve = sc_model.history['elbo_train']
elbo_curve.plot()
```

### Step 5: Train DestVI

```python
DestVI = scvi.model.DestVI

# Register the counts layer of the spatial data
DestVI.setup_anndata(adata_spatial, layer="counts")

# Build DestVI from the trained reference model, then fit it
spatial_model = DestVI.from_rna_model(adata_spatial, sc_model)
spatial_model.train(max_epochs=500)
```

### Step 6: Get Cell Type Proportions

```python
# Per-spot cell type proportions estimated by DestVI
proportions = spatial_model.get_proportions()

# Map each reference cell type to the obs column that will hold its proportion
column_by_type = {
    ct: f'prop_{ct}' for ct in adata_sc.obs['cell_type'].unique()
}
for type_name, column in column_by_type.items():
    adata_spatial.obs[column] = proportions[type_name]

# Plot the first six cell types, three panels per row
columns_to_plot = list(column_by_type.values())[:6]
sq.pl.spatial_scatter(adata_spatial, color=columns_to_plot, ncols=3)
```

---

## Part 2: resolVI Spatial Model

resolVI is a semi-supervised method that learns cell type assignments and spatially-aware representations directly from spatial data, optionally using initial cell type predictions.

**Note**: resolVI is in `scvi.external` (not `scvi.model`).

### Step 1: Prepare Spatial Data

```python
# Load and preprocess
adata = sc.read_visium("spaceranger_output/")

# QC
sc.pp.calculate_qc_metrics(adata, inplace=True)
adata = adata[adata.obs['n_genes_by_counts'] > 200].copy()

# Store counts
adata.layers["counts"] = adata.X.copy()

# HVG selection
sc.pp.highly_variable_genes(
    adata,
    n_top_genes=4000,
    flavor="seurat_v3",
    layer="counts"
)
adata = adata[:, adata.var['highly_variable']].copy()

# Optional: Get initial cell type predictions (e.g., from a reference)
# adata.obs["predicted_celltype"] = ...
```

### Step 2: Setup and Train resolVI

```python
# Setup for resolVI (note: scvi.external, not scvi.model)
scvi.external.RESOLVI.setup_anndata(
    adata,
    labels_key="predicted_celltype",  # Initial cell type predictions
    layer="counts"
)

# Create model (semisupervised=True uses the labels)
model = scvi.external.RESOLVI(adata, semisupervised=True)

# Train
model.train(max_epochs=50)
```

### Step 3: Get Cell Type Predictions

```python
# Predict twice: probabilities (soft=True) first, then labels (soft=False)
cell_type_probs, cell_type_labels = (
    model.predict(adata, num_samples=3, soft=as_probabilities)
    for as_probabilities in (True, False)
)

# Store the refined labels and plot them in space
label_key = "resolvi_celltype"
adata.obs[label_key] = cell_type_labels
sq.pl.spatial_scatter(adata, color=label_key)
```

### Step 4: Get Latent Representation

```python
# Store the resolVI embedding
latent_key = "X_resolVI"
latent = model.get_latent_representation(adata)
adata.obsm[latent_key] = latent

# Neighbor graph on the embedding, followed by UMAP and Leiden clustering
sc.pp.neighbors(adata, use_rep=latent_key)
sc.tl.umap(adata)
sc.tl.leiden(adata, resolution=0.5)

# Show the Leiden clusters in space
cluster_key = "leiden"
sq.pl.spatial_scatter(adata, color=cluster_key)
```

### Step 5: Differential Expression

```python
# Compare T_cell against Tumor using the resolVI labels
comparison = dict(groupby="resolvi_celltype", group1="T_cell", group2="Tumor")
de_results = model.differential_expression(adata, **comparison)

# Show the first 20 rows
first_rows = de_results.head(20)
print(first_rows)
```

### Step 6: Niche Abundance Analysis

```python
# Analyze how cell type neighborhoods differ between conditions
# Requires spatial neighbor graph
sq.gr.spatial_neighbors(adata, coord_type="generic")

niche_results = model.differential_niche_abundance(
    groupby="resolvi_celltype",
    group1="T_cell",
    group2="Tumor",
    neighbor_key="spatial_neighbors"
)
```

### Step 7: Query Mapping (Transfer to New Data)

```python
# Map new spatial data to trained model
query_adata = sc.read_visium("new_sample/")
query_adata.layers["counts"] = query_adata.X.copy()

# Prepare and load query
model.prepare_query_anndata(query_adata, reference_model=model)
query_model = model.load_query_data(query_adata, reference_model=model)

# Fine-tune on query
query_model.train(max_epochs=20)

# Get predictions for query
query_labels = query_model.predict(query_adata, num_samples=3, soft=False)
```

---

## Visualization

### Spatial Proportions

```python
import matplotlib.pyplot as plt

# Plot multiple cell type proportions
cell_types = ['T_cell', 'Tumor', 'Fibroblast', 'Macrophage']
fig, axes = plt.subplots(2, 2, figsize=(12, 12))

for ax, ct in zip(axes.flat, cell_types):
    sq.pl.spatial_scatter(
        adata_spatial,
        color=f'prop_{ct}',
        ax=ax,
        title=ct,
        show=False
    )

plt.tight_layout()
```

### Enrichment by Region

```python
# Cluster spatial data
sc.pp.neighbors(adata_spatial)
sc.tl.leiden(adata_spatial, resolution=0.5)

# Compare proportions across regions
import pandas as pd

cell_types = adata_sc.obs['cell_type'].unique()
prop_cols = [f'prop_{ct}' for ct in cell_types]
region_props = adata_spatial.obs.groupby('leiden')[prop_cols].mean()
print(region_props)

# Heatmap
import seaborn as sns
plt.figure(figsize=(10, 6))
sns.heatmap(region_props.T, annot=True, cmap='viridis')
plt.title('Cell Type Proportions by Region')
```

### Spatial Cell Type Interactions

```python
# Neighborhood enrichment using cell type assignments
sq.gr.spatial_neighbors(adata_spatial)

# Create "dominant cell type" annotation
prop_cols = [f'prop_{ct}' for ct in cell_types]
adata_spatial.obs['dominant_type'] = adata_spatial.obs[prop_cols].idxmax(axis=1)
adata_spatial.obs['dominant_type'] = adata_spatial.obs['dominant_type'].str.replace('prop_', '')

# Co-occurrence analysis
sq.gr.co_occurrence(adata_spatial, cluster_key='dominant_type')
sq.pl.co_occurrence(adata_spatial, cluster_key='dominant_type')
```

---

## Complete DestVI Pipeline

```python
def deconvolve_spatial(
    adata_spatial,
    adata_ref,
    cell_type_key="cell_type",
    n_latent=20,
    max_epochs_ref=200,
    max_epochs_spatial=500
):
    """
    Perform spatial deconvolution using DestVI.

    Parameters
    ----------
    adata_spatial : AnnData
        Spatial transcriptomics data
    adata_ref : AnnData
        Single-cell reference with cell type annotations
    cell_type_key : str
        Column in adata_ref.obs with cell type labels
    n_latent : int
        Latent dimensions
    max_epochs_ref : int
        Training epochs for reference model
    max_epochs_spatial : int
        Training epochs for spatial model

    Returns
    -------
    AnnData with cell type proportions in obs
    """
    import scvi

    # Get common genes
    common_genes = adata_ref.var_names.intersection(adata_spatial.var_names)
    adata_ref = adata_ref[:, common_genes].copy()
    adata_spatial = adata_spatial[:, common_genes].copy()

    # Ensure counts are stored
    if "counts" not in adata_ref.layers:
        adata_ref.layers["counts"] = adata_ref.X.copy()
    if "counts" not in adata_spatial.layers:
        adata_spatial.layers["counts"] = adata_spatial.X.copy()

    # Train reference model
    scvi.model.CondSCVI.setup_anndata(
        adata_ref,
        layer="counts",
        labels_key=cell_type_key
    )

    ref_model = scvi.model.CondSCVI(adata_ref, n_latent=n_latent)
    ref_model.train(max_epochs=max_epochs_ref)

    # Train spatial model
    scvi.model.DestVI.setup_anndata(adata_spatial, layer="counts")

    spatial_model = scvi.model.DestVI.from_rna_model(
        adata_spatial,
        ref_model
    )
    spatial_model.train(max_epochs=max_epochs_spatial)

    # Get proportions
    proportions = spatial_model.get_proportions()

    cell_types = adata_ref.obs[cell_type_key].unique()
    for ct in cell_types:
        adata_spatial.obs[f'prop_{ct}'] = proportions[ct]

    # Add dominant type
    prop_cols = [f'prop_{ct}' for ct in cell_types]
    adata_spatial.obs['dominant_type'] = adata_spatial.obs[prop_cols].idxmax(axis=1)
    adata_spatial.obs['dominant_type'] = adata_spatial.obs['dominant_type'].str.replace('prop_', '')

    return adata_spatial, ref_model, spatial_model

# Run the full pipeline and unpack the annotated data and both models
results = deconvolve_spatial(adata_spatial, adata_sc, cell_type_key="cell_type")
adata_spatial, ref_model, spatial_model = results

# Plot the dominant type next to two proportion columns
panels = ['dominant_type', 'prop_T_cell', 'prop_Tumor']
sq.pl.spatial_scatter(adata_spatial, color=panels, ncols=3)
```

---

## Troubleshooting

| Issue | Cause | Solution |
|-------|-------|----------|
| Few common genes | Different gene naming | Convert gene names (Ensembl ↔ Symbol) |
| Poor deconvolution | Reference doesn't match | Use tissue-matched reference |
| All spots same type | Over-smoothing | Adjust model parameters, check reference diversity |
| NaN proportions | Missing cell types | Ensure all expected types in reference |
| Training slow | Large spatial dataset | Reduce max_epochs, increase batch_size |

## Key References

- Lopez et al. (2022) "DestVI identifies continuums of cell types in spatial transcriptomics data"
- [scvi-tools spatial tutorials](https://docs.scvi-tools.org/en/stable/tutorials/index.html)
