# Troubleshooting Guide for scvi-tools

This reference consolidates diagnosis steps and fixes for common issues across scvi-tools models.

## Quick Diagnosis

| Symptom | Likely Cause | Quick Fix |
|---------|--------------|-----------|
| "X should contain integers" | Normalized data in X | Use `layer="counts"` in setup |
| CUDA out of memory | GPU memory exhausted | Reduce `batch_size`, use smaller model |
| Training loss is NaN | Bad data or learning rate too high | Check for all-zero cells/genes, lower the learning rate |
| Batches not mixing | Too few shared features | Increase HVGs, check gene overlap |
| Over-correction | Too aggressive integration | Use scANVI with labels |
| Import error | Missing dependencies | `pip install "scvi-tools[all]"` |

## Data Format Issues

### Issue: CITE-seq protein data from Seurat is CLR-normalized

**Cause**: Seurat's `NormalizeData(normalization.method = "CLR")` transforms raw ADT counts. totalVI requires raw integer counts for protein data.

**Symptoms**:
- Protein values are not integers
- Protein values contain negative numbers
- Model training produces poor results

**Solution**:
```python
# Check if protein data is normalized
protein = adata.obsm["protein_expression"]
print(f"Min value: {protein.min()}")  # Should be 0 if raw counts
print(f"Contains integers: {np.allclose(protein, protein.astype(int))}")

# If importing from Seurat, use the raw counts assay, not the normalized one
# In R/Seurat, export the RNA assay's counts slot, not the data slot
# GetAssayData(seurat_obj, assay = "ADT", slot = "counts")
```
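
To see why the integer check is the more reliable test, here is a minimal sketch of a log1p-style CLR applied per protein. `clr_log1p` and the toy counts are hypothetical.

```python
import numpy as np


def clr_log1p(counts):
    """Hypothetical log1p-style CLR per protein."""
    counts = np.asarray(counts, dtype=float)
    # Geometric-mean-like scale for each protein (column), computed across cells
    scale = np.exp(np.log1p(counts).mean(axis=0))
    return np.log1p(counts / scale)


raw = np.array([[0, 120], [3, 80], [10, 5]])  # Toy data: 3 cells x 2 proteins
clr = clr_log1p(raw)

print(np.allclose(raw, np.round(raw)))  # True
print(np.allclose(clr, np.round(clr)))  # False
print(clr.min())                        # 0.0
```

Under this formula zeros stay zero, so a minimum of 0 does not prove the data is raw.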

### Issue: "layer not found" or "X should contain integers"

**Cause**: The layer passed to `setup_anndata` does not exist, or the registered matrix holds normalized data. scvi-tools count models require raw integer counts.

**Solution**:
```python
# Check if X contains integers
import numpy as np
print(f"X max: {adata.X.max()}")
print(f"Contains integers: {np.allclose(adata.X.data, adata.X.data.astype(int))}")

# If normalized, recover from raw
if hasattr(adata, 'raw') and adata.raw is not None:
    adata = adata.raw.to_adata()

# Or use existing counts layer
adata.layers["counts"] = adata.X.copy()
scvi.model.SCVI.setup_anndata(adata, layer="counts")
```
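
When it is unclear where the counts live, it can help to test every candidate matrix at once. A minimal sketch, assuming dense arrays or CSR/CSC matrices; `is_raw_counts`, `find_count_sources`, and the toy matrices are hypothetical.

```python
import numpy as np


def is_raw_counts(matrix):
    """Hypothetical check: finite, non-negative, integer-valued entries."""
    # Assumption: sparse inputs are CSR/CSC, so .data holds the stored values
    values = np.asarray(matrix.data if hasattr(matrix, "toarray") else matrix)
    return bool(
        np.isfinite(values).all()
        and (values >= 0).all()
        and np.allclose(values, np.round(values))
    )


def find_count_sources(candidates):
    """Return the names of the matrices that look like raw counts."""
    return [name for name, matrix in candidates.items() if is_raw_counts(matrix)]


counts = np.array([[0.0, 5.0], [2.0, 0.0]])  # Toy data
candidates = {"X": np.log1p(counts), "counts": counts, "scaled": counts - counts.mean()}
print(find_count_sources(candidates))  # ['counts']
```

For a real object, build `candidates` from `adata.X`, the entries of `adata.layers`, and `adata.raw.X` when `adata.raw` is set.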

### Issue: Sparse matrix errors

**Cause**: Incompatible sparse format or dense array expected.

**Solution**:
```python
from scipy.sparse import csr_matrix

# Convert to CSR format (most compatible)
if hasattr(adata.X, 'toarray'):
    adata.X = csr_matrix(adata.X)

# Or convert to dense if small enough
if adata.n_obs * adata.n_vars < 1e8:
    adata.X = adata.X.toarray()
```
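
A rough size estimate shows whether densifying is affordable. This sketch assumes float32 values and int32 CSR indices; `estimate_bytes` and the 10% density are hypothetical.

```python
def estimate_bytes(n_obs, n_vars, density, value_bytes=4, index_bytes=4):
    """Hypothetical estimate of (dense, CSR) size; assumes float32 data, int32 indices."""
    dense = n_obs * n_vars * value_bytes
    nnz = round(n_obs * n_vars * density)
    # CSR stores one value and one column index per nonzero, plus n_obs + 1 row pointers
    csr = nnz * (value_bytes + index_bytes) + (n_obs + 1) * index_bytes
    return dense, csr


dense, csr = estimate_bytes(50_000, 2_000, density=0.1)
print(f"dense: {dense / 1e6:.1f} MB, CSR: {csr / 1e6:.1f} MB")
# dense: 400.0 MB, CSR: 80.2 MB
```

With these sizes CSR stops saving memory at roughly 50% density.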

### Issue: NaN or Inf values in data

**Cause**: Missing values or corrupted data.

**Solution**:
```python
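import numpy as np
from scipy.sparse import csr_matrix

# Check for issues (densifying can need a lot of RAM on large datasets)
X = adata.X.toarray() if hasattr(adata.X, 'toarray') else adata.X
print(f"NaN count: {np.isnan(X).sum()}")
print(f"Inf count: {np.isinf(X).sum()}")
print(f"Negative count: {(X < 0).sum()}")

# Replace NaN/Inf with 0
X = np.nan_to_num(X, nan=0, posinf=0, neginf=0)
# Many negative values usually mean scaled data: reload raw counts instead of clipping
X = np.clip(X, 0, None)  # Ensure non-negative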
adata.X = csr_matrix(X)
```
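
For large sparse matrices, the same checks can run on the stored values only, since implicit zeros are always valid. A minimal sketch, assuming a floating-point NumPy array or CSR/CSC matrix; `clean_in_place` is a hypothetical helper.

```python
import numpy as np


def clean_in_place(matrix):
    """Hypothetical helper: report bad entries, then zero NaN/Inf without densifying."""
    # Assumption: float ndarray, or CSR/CSC matrix whose .data holds the stored values
    values = matrix.data if hasattr(matrix, "toarray") else matrix
    report = {
        "nan": int(np.isnan(values).sum()),
        "inf": int(np.isinf(values).sum()),
        "negative": int((np.isfinite(values) & (values < 0)).sum()),
    }
    # copy=False edits the array in place; finite negatives are reported, not changed
    np.nan_to_num(values, copy=False, nan=0.0, posinf=0.0, neginf=0.0)
    return report


X = np.array([[1.0, np.nan], [np.inf, -2.0]])  # Toy data
report = clean_in_place(X)
print(report)  # {'nan': 1, 'inf': 1, 'negative': 1}
```

On a sparse matrix, calling `eliminate_zeros()` afterwards drops the zeros this leaves in storage.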

### Issue: batch_key or labels_key not found

**Cause**: The key does not match any column name in `adata.obs` (names are case-sensitive).

**Solution**:
```python
# List available columns
print(adata.obs.columns.tolist())

# Check for similar names
for col in adata.obs.columns:
    if 'batch' in col.lower() or 'sample' in col.lower():
        print(f"Potential batch column: {col}")
```
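
Fuzzy matching also catches typos, case differences, and missing underscores, for label columns as well as batch columns. A minimal sketch using `difflib`; `suggest_obs_key` and the column names are hypothetical.

```python
from difflib import get_close_matches


def suggest_obs_key(requested, columns, n=3, cutoff=0.6):
    """Hypothetical helper: return columns whose names resemble the requested key."""
    # Compare trimmed, lowercased names but return the original spelling
    lookup = {col.strip().lower(): col for col in columns}
    matches = get_close_matches(requested.strip().lower(), list(lookup), n=n, cutoff=cutoff)
    return [lookup[match] for match in matches]


columns = ["Batch", "cell_type", "n_genes", "sample_id"]  # Stand-in for adata.obs.columns
print(suggest_obs_key("batch", columns))     # ['Batch']
print(suggest_obs_key("celltype", columns))  # ['cell_type']
```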

## GPU and Memory Issues

### Issue: CUDA out of memory

**Cause**: Model or batch doesn't fit in GPU memory.

**Solutions** (try in order):

```python
# 1. Reduce batch size
model.train(batch_size=64)  # Default is 128

# 2. Use smaller model architecture
model = scvi.model.SCVI(
    adata,
    n_latent=10,   # Default is 10-30
    n_layers=1     # Default is 1-2
)

# 3. Subset to fewer genes
sc.pp.highly_variable_genes(adata, n_top_genes=1500)
adata = adata[:, adata.var['highly_variable']].copy()

# 4. Clear GPU cache between models
import torch
torch.cuda.empty_cache()

# 5. Use CPU if GPU is too small
model.train(accelerator="cpu")
```
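
Reducing the batch size can be automated by halving it after each out-of-memory failure. A minimal sketch, assuming the error surfaces as a `RuntimeError` whose message contains "out of memory"; `train_with_smaller_batches` and `fake_train` are hypothetical.

```python
def train_with_smaller_batches(train_fn, batch_size=128, min_batch_size=16):
    """Hypothetical helper: halve batch_size until train_fn(batch_size) succeeds."""
    while batch_size >= min_batch_size:
        try:
            return train_fn(batch_size), batch_size
        except RuntimeError as err:
            # Assumption: OOM errors mention "out of memory"; re-raise anything else
            if "out of memory" not in str(err).lower():
                raise
            batch_size //= 2
    raise RuntimeError(f"Out of memory at every batch size >= {min_batch_size}")


def fake_train(batch_size):
    """Stand-in for real training that only fits batches of 32 or fewer cells."""
    if batch_size > 32:
        raise RuntimeError("CUDA out of memory")
    return "trained"


print(train_with_smaller_batches(fake_train))  # ('trained', 32)
```

In practice `train_fn` would call `torch.cuda.empty_cache()`, build a fresh model, and pass the value to `model.train(batch_size=...)`.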

### Issue: No GPU detected

**Cause**: CUDA not installed or version mismatch.

**Diagnosis**:
```python
import torch
print(f"CUDA available: {torch.cuda.is_available()}")
print(f"PyTorch version: {torch.__version__}")
print(f"CUDA version: {torch.version.cuda}")
```

**Solution**:
```bash
# Check system CUDA
nvidia-smi
nvcc --version

# Reinstall PyTorch with matching CUDA
pip install torch --index-url https://download.pytorch.org/whl/cu118  # For CUDA 11.8
# Or
pip install torch --index-url https://download.pytorch.org/whl/cu121  # For CUDA 12.1
```
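
The diagnosis outputs can be combined into a likely cause. A minimal sketch, assuming `driver_cuda` is copied by hand from the `nvidia-smi` header and that only a major-version gap is treated as a mismatch; `diagnose_gpu` is hypothetical.

```python
def diagnose_gpu(cuda_available, torch_cuda, driver_cuda):
    """Hypothetical helper mapping the diagnosis outputs to a likely cause.

    cuda_available: torch.cuda.is_available()
    torch_cuda: torch.version.cuda (None for CPU-only builds)
    driver_cuda: CUDA version shown by nvidia-smi, or None if the command fails
    """
    if cuda_available:
        return "ok"
    if torch_cuda is None:
        return "cpu-only torch build"
    if driver_cuda is None:
        return "no NVIDIA driver found"
    # Assumption: compare major versions only
    if int(torch_cuda.split(".")[0]) > int(driver_cuda.split(".")[0]):
        return "driver too old for this torch build"
    return "unclear: check CUDA_VISIBLE_DEVICES and job GPU allocation"


print(diagnose_gpu(False, None, "12.1"))    # cpu-only torch build
print(diagnose_gpu(False, "12.1", "11.8"))  # driver too old for this torch build
```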

### Issue: Memory error with large datasets

**Cause**: Dataset too large for system RAM.

**Solutions**:
```python
# 1. Process in chunks (for very large data)
# Subsample for initial exploration
adata_sample = adata[np.random.choice(adata.n_obs, 50000, replace=False)].copy()

# 2. Use backed mode for AnnData
adata = sc.read_h5ad("large_data.h5ad", backed='r')

# 3. Reduce gene count aggressively
adata = adata[:, adata.var['highly_variable']].copy()
```
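
Per-gene statistics can be accumulated in chunks, so only one block of cells is in RAM at a time. A minimal sketch, assuming `X[start:stop]` returns an in-memory dense or sparse block (expected for a backed `adata.X`, but check on your data); `gene_stats_in_chunks` is hypothetical.

```python
import numpy as np


def gene_stats_in_chunks(X, chunk_size=10_000):
    """Hypothetical helper: per-gene mean and number of cells with nonzero counts."""
    n_obs, n_vars = X.shape
    total = np.zeros(n_vars)
    detected = np.zeros(n_vars, dtype=np.int64)
    for start in range(0, n_obs, chunk_size):
        # Assumption: row slicing loads just this block into memory
        chunk = X[start:min(start + chunk_size, n_obs)]
        # asarray + ravel flattens the 2D result that sparse sums can return
        total += np.asarray(chunk.sum(axis=0)).ravel()
        detected += np.asarray((chunk > 0).sum(axis=0)).ravel()
    return total / n_obs, detected


X = np.array([[0, 2], [1, 0], [0, 4], [3, 2], [0, 0]])  # Toy data: 5 cells x 2 genes
means, detected = gene_stats_in_chunks(X, chunk_size=2)
print(means, detected)  # [0.8 1.6] [2 3]
```

The `detected` vector can drive a gene filter before the matrix is loaded.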

## Training Issues

### Issue: Training loss is NaN

**Cause**: Numerical instability, bad data, or learning rate issues.

**Solutions**:
```python
# 1. Check for problematic cells/genes
sc.pp.filter_cells(adata, min_genes=200)
sc.pp.filter_genes(adata, min_cells=3)

# 2. Remove cells with zero counts
adata = adata[adata.X.sum(axis=1) > 0].copy()

# 3. Use gradient clipping (built into scvi-tools)
model.train(max_epochs=200, early_stopping=True)
```
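
Gradient clipping limits the size of each update while keeping its direction. This NumPy sketch illustrates clipping by global norm and is not the scvi-tools or Lightning implementation; `clip_by_global_norm` and the toy gradients are hypothetical.

```python
import numpy as np


def clip_by_global_norm(grads, max_norm):
    """Hypothetical illustration: rescale grads so their joint L2 norm is <= max_norm."""
    total_norm = np.sqrt(sum(float((g ** 2).sum()) for g in grads))
    if total_norm <= max_norm:
        return grads
    # One shared factor preserves the direction of the overall update
    return [g * (max_norm / total_norm) for g in grads]


grads = [np.array([3.0, 0.0]), np.array([4.0])]  # Toy gradients with joint norm 5
clipped = clip_by_global_norm(grads, max_norm=1.0)
print(clipped)
```

Clipping tames large finite gradients but cannot repair a loss that is already NaN, so the data checks come first.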

### Issue: Training doesn't converge

**Cause**: Insufficient epochs, poor hyperparameters, or data issues.

**Solutions**:
```python
# 1. Train longer
model.train(max_epochs=400)

# 2. Check training curves
import matplotlib.pyplot as plt
plt.plot(model.history['elbo_train'])
plt.plot(model.history['elbo_validation'])
plt.xlabel('Epoch')
plt.ylabel('ELBO')
plt.legend(['Train', 'Validation'])

# 3. Adjust model size for data size
# Small data (<10k cells): smaller model
model = scvi.model.SCVI(adata, n_latent=10, n_layers=1, dropout_rate=0.2)

# Large data (>100k cells): can use larger model
model = scvi.model.SCVI(adata, n_latent=30, n_layers=2)
```
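
Reading the curves by eye can be backed up with a simple plateau test that compares the mean loss of the last two windows of epochs. `has_plateaued`, the window size, and the tolerance are assumptions for illustration, not scvi-tools defaults.

```python
import numpy as np


def has_plateaued(losses, window=10, rel_tol=1e-3):
    """Hypothetical heuristic: True if the last two windows differ by <= rel_tol."""
    losses = np.asarray(losses, dtype=float).ravel()
    if losses.size < 2 * window:
        return False  # Too few epochs to judge
    previous = losses[-2 * window:-window].mean()
    latest = losses[-window:].mean()
    return bool(abs(previous - latest) <= rel_tol * abs(previous))


still_falling = np.linspace(1000, 600, 50)           # Toy curve, steady decline
flattened = 500 + 400 * np.exp(-np.arange(200) / 10)  # Toy curve, levels off at 500

print(has_plateaued(still_falling))  # False
print(has_plateaued(flattened))      # True
```

For a trained model, pass `model.history['elbo_train']`; a `False` result suggests more epochs may help.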

### Issue: Overfitting (validation loss increases)

**Cause**: Model too complex or trained too long.

**Solutions**:
```python
# 1. Enable early stopping
model.train(early_stopping=True, early_stopping_patience=10)

# 2. Add regularization
model = scvi.model.SCVI(adata, dropout_rate=0.2)

# 3. Reduce model complexity
model = scvi.model.SCVI(adata, n_layers=1)
```
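
Patience is the number of validation checks without improvement that are tolerated before training stops. A minimal sketch of that rule, assuming one check per epoch; `stopping_epoch` and the losses are hypothetical, and the library callback may differ in details.

```python
def stopping_epoch(val_losses, patience, min_delta=0.0):
    """Hypothetical illustration: 0-based epoch where early stopping triggers, or None."""
    best = float("inf")
    checks_without_improvement = 0
    for epoch, loss in enumerate(val_losses):
        if loss < best - min_delta:
            best = loss
            checks_without_improvement = 0  # Any new best resets the counter
        else:
            checks_without_improvement += 1
            if checks_without_improvement >= patience:
                return epoch
    return None


losses = [10.0, 8.0, 7.0, 7.5, 7.2, 7.8, 8.0]  # Toy curve, best at epoch 2
print(stopping_epoch(losses, patience=3))   # 5
print(stopping_epoch(losses, patience=10))  # None
```

A small patience stops sooner but can be triggered by noise in the validation curve.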

## Integration Issues

### Issue: Batches don't mix

**Cause**: Too few shared features, strong biological differences, or technical issues.

**Solutions**:
```python
# 1. Check gene overlap between batches
for batch in adata.obs['batch'].unique():
    batch_genes = adata[adata.obs['batch'] == batch].var_names
    print(f"{batch}: {len(batch_genes)} genes")

# 2. Use more HVGs
sc.pp.highly_variable_genes(adata, n_top_genes=4000, batch_key="batch")

# 3. Train longer
model.train(max_epochs=400)

# 4. Increase latent dimensions
model = scvi.model.SCVI(adata, n_latent=50)
```
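
To compare these options, mixing can be scored as the entropy of batch labels among each cell's nearest neighbors in latent space. A minimal brute-force sketch for a few thousand cells and at least two batches; `batch_mixing_entropy`, `k=15`, and the simulated points are assumptions.

```python
import numpy as np


def batch_mixing_entropy(latent, batches, k=15):
    """Hypothetical score in [0, 1]: mean normalized batch entropy among k neighbors."""
    latent = np.asarray(latent, dtype=float)
    names, codes = np.unique(np.asarray(batches), return_inverse=True)
    # All pairwise squared distances (O(n^2) memory, so subsample large datasets)
    sq = (latent ** 2).sum(axis=1)
    dist = sq[:, None] + sq[None, :] - 2 * latent @ latent.T
    np.fill_diagonal(dist, np.inf)  # A cell is not its own neighbor
    neighbor_codes = codes[np.argsort(dist, axis=1)[:, :k]]
    freqs = np.stack([(neighbor_codes == b).mean(axis=1) for b in range(len(names))], axis=1)
    logs = np.log(np.where(freqs > 0, freqs, 1.0))  # Treat 0 * log(0) as 0
    return float(-(freqs * logs).sum(axis=1).mean() / np.log(len(names)))


rng = np.random.default_rng(0)
batches = np.repeat(["a", "b"], 100)
mixed = rng.normal(size=(200, 2))                       # Simulated overlapping batches
separated = mixed + 50.0 * (batches == "b")[:, None]    # Batch b shifted far away

print(batch_mixing_entropy(mixed, batches))      # Close to 1
print(batch_mixing_entropy(separated, batches))  # Zero
```

For real data, pass `model.get_latent_representation()`. Unequal batch sizes lower the achievable score, and a high score alone does not rule out over-correction.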

### Issue: Over-correction (biological signal lost)

**Cause**: The model removes biological variation along with the batch effect, often because batch is confounded with cell type or condition.

**Solutions**:
```python
# 1. Use scANVI with cell type labels
scvi.model.SCANVI.from_scvi_model(scvi_model, labels_key="cell_type")

# 2. Reduce model capacity
model = scvi.model.SCVI(adata, n_latent=10)

# 3. Use categorical covariates instead of batch_key
scvi.model.SCVI.setup_anndata(
    adata,
    layer="counts",
    categorical_covariate_keys=["batch"]  # Less aggressive than batch_key
)
```
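
Cell types found almost entirely in one batch are the most exposed to over-correction, so it is worth listing them first. A minimal sketch, assuming batches of comparable size; `labels_confounded_with_batch`, the 90% cutoff, and the toy labels are hypothetical.

```python
from collections import Counter, defaultdict


def labels_confounded_with_batch(labels, batches, max_share=0.9):
    """Hypothetical helper: map each label dominated by one batch to that batch."""
    counts = defaultdict(Counter)
    for label, batch in zip(labels, batches):
        counts[label][batch] += 1
    flagged = {}
    for label, per_batch in counts.items():
        top_batch, top_count = per_batch.most_common(1)[0]
        # Assumption: a share above max_share indicates confounding
        if top_count / sum(per_batch.values()) > max_share:
            flagged[label] = top_batch
    return flagged


labels = ["T", "T", "T", "T", "B", "B", "B"]   # Stand-in for adata.obs['cell_type']
batches = ["a", "a", "b", "b", "b", "b", "b"]  # Stand-in for adata.obs['batch']
print(labels_confounded_with_batch(labels, batches))  # {'B': 'b'}
```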

### Issue: One batch dominates clusters

**Cause**: Unbalanced batch sizes or incomplete integration.

**Solutions**:
```python
# 1. Check batch distribution
print(adata.obs['batch'].value_counts())

# 2. Subsample to balance
from sklearn.utils import resample
balanced = []
min_size = adata.obs['batch'].value_counts().min()
for batch in adata.obs['batch'].unique():
    batch_data = adata[adata.obs['batch'] == batch]
    balanced.append(batch_data[np.random.choice(len(batch_data), min_size, replace=False)])
adata_balanced = sc.concat(balanced)
```
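
Shrinking every batch to the smallest one wastes most of the data when one batch is tiny. A gentler alternative is to cap batch size and leave small batches intact. `cap_batch_sizes` and the sizes below are hypothetical.

```python
import numpy as np


def cap_batch_sizes(batches, cap, seed=0):
    """Hypothetical helper: sorted row indices with at most `cap` cells per batch."""
    batches = np.asarray(batches)
    rng = np.random.default_rng(seed)
    keep = []
    for name in np.unique(batches):
        idx = np.flatnonzero(batches == name)
        if idx.size > cap:
            idx = rng.choice(idx, cap, replace=False)  # Downsample large batches only
        keep.append(idx)
    return np.sort(np.concatenate(keep))


batches = np.repeat(["a", "b", "c"], [1000, 300, 50])  # Toy batch labels
keep = cap_batch_sizes(batches, cap=300)
print(len(keep))  # 650
```

Apply the result with `adata[keep].copy()`.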

## Model-Specific Issues

### scANVI: Poor label transfer

**Solutions**:
```python
# 1. Check label distribution
print(adata.obs['cell_type'].value_counts())

# 2. Use Unknown for low-confidence cells
adata.obs.loc[adata.obs['prediction_score'] < 0.5, 'cell_type'] = 'Unknown'

# 3. Train scVI longer before scANVI
scvi_model.train(max_epochs=300)
scanvi_model = scvi.model.SCANVI.from_scvi_model(scvi_model, labels_key="cell_type")
scanvi_model.train(max_epochs=100)
```
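
One way to obtain a `prediction_score` is to take the highest class probability per cell. A minimal sketch, assuming a cells-by-labels probability matrix such as the one from `scanvi_model.predict(soft=True)`; `confident_labels` and the toy probabilities are hypothetical.

```python
import numpy as np


def confident_labels(probs, label_names, threshold=0.5, unknown="Unknown"):
    """Hypothetical helper: best label per cell, or `unknown` below the threshold."""
    probs = np.asarray(probs, dtype=float)
    scores = probs.max(axis=1)  # Assumption: top probability serves as the score
    best = np.asarray(label_names)[probs.argmax(axis=1)]
    return np.where(scores < threshold, unknown, best), scores


probs = [[0.90, 0.05, 0.05], [0.40, 0.35, 0.25], [0.10, 0.10, 0.80]]  # Toy values
labels, scores = confident_labels(probs, ["T", "B", "NK"])
print(labels.tolist())  # ['T', 'Unknown', 'NK']
```

Classifier probabilities can be overconfident, so inspect the score histogram before settling on a threshold.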

### totalVI: Noisy protein signal

**Solutions**:
```python
# 1. Use denoised protein values
_, protein_denoised = model.get_normalized_expression(return_mean=True)

# 2. Check isotype controls
# Isotype controls should have low expression
for i, name in enumerate(adata.uns["protein_names"]):
    if 'isotype' in name.lower():
        print(f"{name}: mean={adata.obsm['protein_expression'][:, i].mean():.1f}")
```
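
Isotype controls can also serve as a rough background level for spotting antibodies with little signal. This is a heuristic sketch, not part of totalVI; `proteins_near_background`, the 95th-percentile rule, and the toy counts are assumptions.

```python
import numpy as np


def proteins_near_background(protein, names, quantile=0.95):
    """Hypothetical heuristic: proteins whose upper quantile is within isotype range."""
    protein = np.asarray(protein, dtype=float)
    is_isotype = np.array(["isotype" in name.lower() for name in names])
    if not is_isotype.any():
        raise ValueError("No isotype controls found")
    background = np.quantile(protein[:, is_isotype], quantile)  # Pooled over controls
    upper = np.quantile(protein, quantile, axis=0)              # One value per protein
    return [
        name for name, value, iso in zip(names, upper, is_isotype)
        if not iso and value <= background
    ]


names = ["CD3", "CD19", "IgG1_isotype"]
protein = [[50, 1, 2], [80, 0, 3], [2, 2, 1], [60, 1, 2]]  # Toy counts
print(proteins_near_background(protein, names))  # ['CD19']
```

Markers of rare populations (under about 5% of cells) can be flagged too, so review the list before dropping anything.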

### PeakVI: Poor clustering

**Solutions**:
```python
# 1. Use more variable peaks
from sklearn.feature_selection import VarianceThreshold
selector = VarianceThreshold(threshold=0.05)
adata = adata[:, selector.fit(adata.X).get_support()].copy()

# 2. Binarize data
adata.X = (adata.X > 0).astype(np.float32)
```
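
On binarized data, a peak open in a fraction `p` of cells has variance `p * (1 - p)`, so a variance threshold is equivalent to a frequency window. A short sketch of that conversion; `kept_frequency_range` is a hypothetical helper.

```python
import math


def kept_frequency_range(threshold):
    """Hypothetical helper: range of p where p * (1 - p) exceeds the threshold."""
    if not 0 <= threshold < 0.25:
        raise ValueError("Binary variance is at most 0.25")
    # Roots of p^2 - p + threshold = 0
    half_width = math.sqrt(1 - 4 * threshold) / 2
    return 0.5 - half_width, 0.5 + half_width


low, high = kept_frequency_range(0.05)
print(f"{low:.3f} {high:.3f}")  # 0.053 0.947
```

A threshold of 0.05 therefore drops peaks open in fewer than about 5% of cells, which may include peaks specific to rare cell types.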

### MultiVI: Different cell counts between modalities

**Solutions**:
```python
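# For paired (multiome) cells, ensure the same cells in the same order
# RNA-only or ATAC-only cells can be passed to MultiVI separately as unpaired data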
common_cells = adata_rna.obs_names.intersection(adata_atac.obs_names)
adata_rna = adata_rna[common_cells].copy()
adata_atac = adata_atac[common_cells].copy()
```
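
An empty or tiny intersection often means the two pipelines decorated the barcodes differently. A minimal sketch, assuming a single sample with 16-base barcodes; `match_cells` and the name formats are hypothetical.

```python
import re


def match_cells(rna_names, atac_names):
    """Hypothetical helper: pair names that share the same 16-base barcode."""
    def index(names):
        table = {}
        for name in names:
            match = re.search(r"[ACGT]{16}", name)  # Assumed barcode format
            key = match.group(0) if match else name
            if key in table:
                raise ValueError(f"Duplicate barcode {key}: match per sample instead")
            table[key] = name
        return table

    rna, atac = index(rna_names), index(atac_names)
    return [(rna[key], atac[key]) for key in rna if key in atac]


rna_names = ["AAACAGCCAAGGAATC-1", "AAACAGCCAATCCCTT-1"]             # Toy names
atac_names = ["s1#TTTGTTGGTTGGTTAG-1", "s1#AAACAGCCAAGGAATC-1"]      # Toy names
pairs = match_cells(rna_names, atac_names)
print(pairs)  # [('AAACAGCCAAGGAATC-1', 's1#AAACAGCCAAGGAATC-1')]
```

Indexing each object with its side of `pairs` yields the same cells in the same order.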

### DestVI: Poor deconvolution

**Solutions**:
```python
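# 1. Check gene overlap, then subset both objects to the same genes in the same order
common_genes = adata_ref.var_names.intersection(adata_spatial.var_names)
print(f"Common genes: {len(common_genes)}")  # Should be >1000
adata_ref = adata_ref[:, common_genes].copy()
adata_spatial = adata_spatial[:, common_genes].copy()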

# 2. Use tissue-matched reference
# Reference should contain all cell types expected in spatial data

# 3. Check reference quality
print(adata_ref.obs['cell_type'].value_counts())
```
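
Low overlap is often a naming problem rather than a biological one. This sketch checks for case differences and for Ensembl IDs mixed with gene symbols; `gene_overlap_report`, the ID pattern, and the toy gene lists are assumptions.

```python
import re

ENSEMBL_GENE = re.compile(r"ENS[A-Z]*G\d{11}")  # Assumed Ensembl gene ID pattern


def gene_overlap_report(ref_genes, spatial_genes):
    """Hypothetical helper: overlap counts plus the share of Ensembl-style IDs."""
    ref, spatial = set(ref_genes), set(spatial_genes)

    def ensembl_share(genes):
        return sum(bool(ENSEMBL_GENE.match(g)) for g in genes) / max(len(genes), 1)

    return {
        "exact": len(ref & spatial),
        "case_insensitive": len({g.upper() for g in ref} & {g.upper() for g in spatial}),
        "ref_ensembl_share": ensembl_share(ref),
        "spatial_ensembl_share": ensembl_share(spatial),
    }


report = gene_overlap_report(["Cd3e", "Ms4a1", "Lyz2"], ["CD3E", "MS4A1", "LYZ"])
print(report["exact"], report["case_insensitive"])  # 0 2
```

A large gap between the two counts can point to a mouse/human mismatch; uppercasing names is not a substitute for ortholog mapping.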

## Version Compatibility

### scvi-tools 1.x vs 0.x API changes

Key differences:
```python
# 0.x API
scvi.data.setup_anndata(adata, ...)

# 1.x API (current)
scvi.model.SCVI.setup_anndata(adata, ...)
```

### Check versions
```python
import scvi
import scanpy as sc
import anndata
import torch

print(f"scvi-tools: {scvi.__version__}")
print(f"scanpy: {sc.__version__}")
print(f"anndata: {anndata.__version__}")
print(f"torch: {torch.__version__}")
```

### Recommended minimum versions (as of late 2024)
```
scvi-tools>=1.0.0
scanpy>=1.9.0
anndata>=0.9.0
torch>=2.0.0
```
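
These minimums can be checked without importing the packages. A minimal sketch that compares only the first three numeric version components and ignores pre-release tags; `parse_version` and `check_versions` are hypothetical helpers.

```python
import re
from importlib.metadata import PackageNotFoundError, version

MINIMUMS = {"scvi-tools": "1.0.0", "scanpy": "1.9.0", "anndata": "0.9.0", "torch": "2.0.0"}


def parse_version(text):
    """Hypothetical parser: '2.1.0+cu118' -> (2, 1, 0); assumes a numeric prefix."""
    parts = tuple(int(p) for p in re.match(r"\d+(\.\d+)*", text).group(0).split("."))
    return (parts + (0, 0, 0))[:3]  # Pad so '1.9' compares equal to '1.9.0'


def check_versions(minimums, get_version=version):
    """Return 'ok', 'too old', or 'missing' for each package."""
    status = {}
    for package, minimum in minimums.items():
        try:
            installed = get_version(package)
        except PackageNotFoundError:
            status[package] = "missing"
            continue
        ok = parse_version(installed) >= parse_version(minimum)
        status[package] = "ok" if ok else "too old"
    return status


print(check_versions(MINIMUMS))
```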

## Getting Help

1. **Check documentation**: https://docs.scvi-tools.org/
2. **GitHub issues**: https://github.com/scverse/scvi-tools/issues
3. **Discourse forum**: https://discourse.scverse.org/
4. **Tutorials**: https://docs.scvi-tools.org/en/stable/tutorials/index.html

When reporting issues, include:
- scvi-tools version (`scvi.__version__`)
- Python version
- Full error traceback
- Minimal reproducible example
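
The version details can be collected in one step. A minimal sketch using only the standard library; `environment_report` is a hypothetical helper and the package list is an assumption to extend as needed.

```python
import platform
from importlib.metadata import PackageNotFoundError, version


def environment_report(packages=("scvi-tools", "scanpy", "anndata", "torch")):
    """Hypothetical helper: text block to paste into an issue report."""
    lines = [f"python: {platform.python_version()}", f"platform: {platform.platform()}"]
    for package in packages:
        try:
            lines.append(f"{package}: {version(package)}")
        except PackageNotFoundError:
            lines.append(f"{package}: not installed")
    return "\n".join(lines)


print(environment_report())
```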
