---
name: single-cell-rna-qc
description: Performs quality control on single-cell RNA-seq data (.h5ad or .h5 files) using scverse best practices with MAD-based filtering and comprehensive visualizations. Use when users request QC analysis, filtering low-quality cells, assessing data quality, or following scverse/scanpy best practices for single-cell analysis.
---

# Single-Cell RNA-seq Quality Control

Automated QC workflow for single-cell RNA-seq data following scverse best practices.

## When to Use This Skill

Use when users:
- Request quality control or QC on single-cell RNA-seq data
- Want to filter low-quality cells or assess data quality
- Need QC visualizations or metrics
- Ask to follow scverse/scanpy best practices
- Request median absolute deviation (MAD) filtering or outlier detection

**Supported input formats:**
- `.h5ad` files (AnnData format from scanpy/Python workflows)
- `.h5` files (10x Genomics Cell Ranger output)

**Default recommendation**: Use Approach 1 (complete pipeline) unless the user has specific custom requirements or explicitly requests non-standard filtering logic.

## Approach 1: Complete QC Pipeline (Recommended for Standard Workflows)

For standard QC following scverse best practices, use the convenience script `scripts/qc_analysis.py`:

```bash
python3 scripts/qc_analysis.py input.h5ad
# or for 10x Genomics .h5 files:
python3 scripts/qc_analysis.py raw_feature_bc_matrix.h5
```

The script automatically detects the file format and loads it appropriately.
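
A minimal sketch of a loader that picks the reader based on the file extension. The helpers `detect_format` and `load_counts` are hypothetical:

```python
from pathlib import Path


def detect_format(path):
    """Hypothetical helper: guess the input format from the file extension."""
    suffix = Path(path).suffix.lower()
    if suffix == '.h5ad':
        return 'h5ad'
    if suffix == '.h5':
        return '10x_h5'  # Cell Ranger output
    raise ValueError(f'Unsupported input format: {suffix}')


def load_counts(path):
    """Hypothetical helper: load either format into an AnnData object."""
    if detect_format(path) == 'h5ad':
        import anndata as ad  # Import only the reader that is needed
        return ad.read_h5ad(path)

    import scanpy as sc
    adata = sc.read_10x_h5(path)
    adata.var_names_make_unique()  # Gene symbols in 10x files can repeat
    return adata
```

A loader like this is useful with Approach 2 when the input is a `.h5` file, since `ad.read_h5ad` only reads the AnnData format.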

**When to use this approach:**
- Standard QC workflow with adjustable thresholds (all cells filtered the same way)
- Batch processing multiple datasets
- Quick exploratory analysis
- User wants the "just works" solution

**Requirements:** anndata, scanpy, scipy, matplotlib, seaborn, numpy

**Parameters:**

Customize filtering thresholds and gene patterns using command-line parameters:
- `--output-dir` - Output directory
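- `--mad-counts`, `--mad-genes`, `--mad-mt` - MAD thresholds for total counts, detected genes, and MT% (larger values are more permissive)
- `--mt-threshold` - Hard cutoff on mitochondrial percentage
- `--min-cells` - Minimum number of cells in which a gene must be detected to be kept
- `--mt-pattern`, `--ribo-pattern`, `--hb-pattern` - Species-specific name patterns for mitochondrial, ribosomal, and hemoglobin genes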

Use `--help` to see current default values.
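
As a sketch of batch processing with custom parameters, the loop below runs the script once per dataset. The `data/` directory, the `build_qc_command` helper, the output directory naming, and the parameter values are illustrative:

```python
import subprocess
import sys
from pathlib import Path


def build_qc_command(input_path, mt_threshold=10, min_cells=20):
    """Hypothetical helper: assemble the command line for one dataset."""
    input_path = Path(input_path)
    return [
        sys.executable, 'scripts/qc_analysis.py', str(input_path),
        '--output-dir', f'{input_path.stem}_custom_qc',  # Example naming scheme
        '--mt-threshold', str(mt_threshold),  # Illustrative value
        '--min-cells', str(min_cells),
    ]


# Assumes the input files live in a hypothetical data/ directory
for sample in sorted(Path('data').glob('*.h5ad')):
    # check=True stops the batch at the first dataset that fails
    subprocess.run(build_qc_command(sample), check=True)
```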

**Outputs:**

All files are saved to the `<input_basename>_qc_results/` directory by default (or to the directory specified by `--output-dir`):
- `qc_metrics_before_filtering.png` - Pre-filtering visualizations
- `qc_filtering_thresholds.png` - MAD-based threshold overlays
- `qc_metrics_after_filtering.png` - Post-filtering quality metrics
- `<input_basename>_filtered.h5ad` - Clean, filtered dataset ready for downstream analysis
- `<input_basename>_with_qc.h5ad` - Original data with QC annotations preserved

If copying outputs for user access, copy individual files (not the entire directory) so users can preview them directly.
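
One way to do this, assuming the results directory holds the `.png` and `.h5ad` files listed above (the `copy_qc_outputs` helper is hypothetical):

```python
import shutil
from pathlib import Path


def copy_qc_outputs(results_dir, dest_dir):
    """Hypothetical helper: copy plots and datasets one file at a time."""
    dest = Path(dest_dir)
    dest.mkdir(parents=True, exist_ok=True)
    copied = []
    for src in sorted(Path(results_dir).iterdir()):
        # Skip subdirectories and anything that is not a plot or dataset
        if src.is_file() and src.suffix in {'.png', '.h5ad'}:
            target = dest / src.name
            shutil.copy2(src, target)  # copy2 also tries to keep file metadata
            copied.append(target)
    return copied
```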

### Workflow Steps

The script performs the following steps:

1. **Calculate QC metrics** - Count depth, gene detection, mitochondrial/ribosomal/hemoglobin content
2. **Apply MAD-based filtering** - Permissive outlier detection that removes cells lying too many MADs from the median for counts, genes, or MT%
3. **Filter genes** - Remove genes detected in fewer than `--min-cells` cells
4. **Generate visualizations** - Comprehensive before/after plots with threshold overlays
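
Steps 1 to 3 can be sketched on a toy count matrix. The MAD is the median of the absolute deviations from the median, and a cell is flagged when its deviation exceeds `n_mads` times the MAD. The toy data, the `mad_outliers` helper, the log transform of total counts, the two-sided test, and the thresholds (5 MADs, 3 MADs, 2 cells) are assumptions for illustration, not the script's confirmed behavior:

```python
from math import log1p
from statistics import median


def mad_outliers(values, n_mads):
    """Hypothetical helper: True where a value is more than n_mads MADs from the median."""
    center = median(values)
    mad = median(abs(v - center) for v in values)
    return [abs(v - center) > n_mads * mad for v in values]


# Made-up counts: rows are cells, columns are genes (RARE1 is a placeholder name)
genes = ['MT-CO1', 'MT-ND1', 'ACTB', 'GAPDH', 'RARE1']
counts = [
    [5, 5, 50, 40, 0],
    [6, 4, 55, 45, 0],
    [4, 4, 45, 37, 0],
    [5, 6, 52, 41, 1],
    [40, 35, 15, 10, 0],  # Mostly mitochondrial reads
]

# Step 1: per-cell count depth and mitochondrial percentage
mt_cols = [j for j, gene in enumerate(genes) if gene.startswith('MT-')]
totals = [sum(row) for row in counts]
pct_mt = [
    100 * sum(row[j] for j in mt_cols) / total if total else 0.0
    for row, total in zip(counts, totals)
]

# Step 2: drop cells that are outliers on either metric (thresholds are assumed)
depth_outlier = mad_outliers([log1p(t) for t in totals], n_mads=5)
mt_outlier = mad_outliers(pct_mt, n_mads=3)
keep_cells = [not (d or m) for d, m in zip(depth_outlier, mt_outlier)]
kept_rows = [row for row, keep in zip(counts, keep_cells) if keep]

# Step 3: keep genes detected in at least min_cells of the remaining cells
min_cells = 2
kept_genes = [
    gene for j, gene in enumerate(genes)
    if sum(row[j] > 0 for row in kept_rows) >= min_cells
]

print(keep_cells)  # [True, True, True, True, False]
print(kept_genes)  # ['MT-CO1', 'MT-ND1', 'ACTB', 'GAPDH']
```

Because the cutoffs come from each dataset's own median and spread, they adapt to sequencing depth and tissue. If more than half of the cells share the same value, the MAD is 0 and any deviation is flagged, which is one reason to check the threshold plots.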

## Approach 2: Modular Building Blocks (For Custom Workflows)

For custom analysis workflows or non-standard requirements, use the modular utility functions from `scripts/qc_core.py` and `scripts/qc_plotting.py`:

```python
# Run from scripts/ directory, or add scripts/ to sys.path if needed
import anndata as ad
from qc_core import calculate_qc_metrics, detect_outliers_mad, filter_cells
from qc_plotting import plot_qc_distributions  # Only if visualization needed

adata = ad.read_h5ad('input.h5ad')
calculate_qc_metrics(adata, inplace=True)
# ... custom analysis logic here
```

**When to use this approach:**
- Different workflow needed (skip steps, change order, apply different thresholds to subsets)
- Conditional logic (e.g., filter neurons differently than other cells)
- Partial execution (only metrics/visualization, no filtering)
- Integration with other analysis steps in a larger pipeline
- Custom filtering criteria beyond what command-line params support

**Available utility functions:**

From `qc_core.py` (core QC operations):
- `calculate_qc_metrics(adata, mt_pattern, ribo_pattern, hb_pattern, inplace=True)` - Calculate QC metrics and annotate adata
- `detect_outliers_mad(adata, metric, n_mads, verbose=True)` - MAD-based outlier detection, returns a boolean mask of outlier cells
- `apply_hard_threshold(adata, metric, threshold, operator='>', verbose=True)` - Apply a hard cutoff, returns a boolean mask of cells that meet the condition
- `filter_cells(adata, mask, inplace=False)` - Keep cells where `mask` is `True` (invert outlier masks with `~` first)
- `filter_genes(adata, min_cells=20, min_counts=None, inplace=True)` - Filter genes by detection
- `print_qc_summary(adata, label='')` - Print summary statistics

From `qc_plotting.py` (visualization):
- `plot_qc_distributions(adata, output_path, title)` - Generate comprehensive QC plots
- `plot_filtering_thresholds(adata, outlier_masks, thresholds, output_path)` - Visualize filtering thresholds
- `plot_qc_after_filtering(adata, output_path)` - Generate post-filtering plots
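
A minimal sketch of how these utilities can be chained, assuming the detection functions return `True` for cells that fail a check and `filter_cells` keeps cells marked `True`. The helpers `keep_mask` and `run_custom_qc` are hypothetical, the metric names `total_counts` and `n_genes_by_counts` assume scanpy's naming, and the thresholds are illustrative:

```python
def keep_mask(*fail_masks):
    """Hypothetical helper: True for cells that fail none of the checks."""
    return [not any(flags) for flags in zip(*fail_masks)]


def run_custom_qc(adata):
    """Hypothetical wrapper combining MAD-based and hard-threshold filters."""
    # Imported here so keep_mask works without scripts/ on sys.path
    import numpy as np
    from qc_core import (
        apply_hard_threshold, calculate_qc_metrics, detect_outliers_mad,
        filter_cells, filter_genes,
    )

    calculate_qc_metrics(adata, inplace=True)
    keep = keep_mask(
        detect_outliers_mad(adata, 'total_counts', 5),        # Assumed metric name
        detect_outliers_mad(adata, 'n_genes_by_counts', 5),   # Assumed metric name
        apply_hard_threshold(adata, 'pct_counts_mt', 10, operator='>'),
    )
    filtered = filter_cells(adata, np.asarray(keep))
    # Filter genes after cells so detection counts reflect the retained cells
    filter_genes(filtered, min_cells=20, inplace=True)
    return filtered


# A cell survives only if every check passed
print(keep_mask([True, False, False], [False, False, True]))  # [False, True, False]
```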

**Example custom workflows:**

**Example 1: Only calculate metrics and visualize, don't filter yet**
```python
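import anndata as ad
from qc_core import calculate_qc_metrics, print_qc_summary
from qc_plotting import plot_qc_distributions

adata = ad.read_h5ad('input.h5ad')
calculate_qc_metrics(adata, inplace=True)  # Annotates adata; nothing is removed
plot_qc_distributions(adata, 'qc_before.png', title='Initial QC')
print_qc_summary(adata, label='Before filtering')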
```

**Example 2: Apply only MT% filtering, leave other metrics unfiltered**
```python
adata = ad.read_h5ad('input.h5ad')
calculate_qc_metrics(adata, inplace=True)

# Only filter high MT% cells
high_mt = apply_hard_threshold(adata, 'pct_counts_mt', 10, operator='>')
adata_filtered = filter_cells(adata, ~high_mt)
adata_filtered.write('filtered.h5ad')
```

**Example 3: Different thresholds for different subsets**
```python
adata = ad.read_h5ad('input.h5ad')
calculate_qc_metrics(adata, inplace=True)

# Apply type-specific QC (assumes cell_type metadata exists)
neurons = adata.obs['cell_type'] == 'neuron'
other_cells = ~neurons

# Neurons tolerate higher MT%, other cells use stricter threshold
neuron_qc = apply_hard_threshold(adata[neurons], 'pct_counts_mt', 15, operator='>')
other_qc = apply_hard_threshold(adata[other_cells], 'pct_counts_mt', 8, operator='>')
```

## Best Practices

1. **Be permissive with filtering** - Default thresholds intentionally retain most cells to avoid losing rare populations
2. **Inspect visualizations** - Always review before/after plots to ensure filtering makes biological sense
3. **Consider dataset-specific factors** - Some tissues and cell types naturally have higher mitochondrial content (e.g., neurons, cardiomyocytes)
4. **Check gene annotations** - Mitochondrial gene prefixes vary by species (`mt-` for mouse, `MT-` for human)
5. **Iterate if needed** - QC parameters may need adjustment based on the specific experiment or tissue type
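
The annotation check matters because a prefix that matches no genes yields 0% mitochondrial content, so MT% filters remove nothing. A minimal sketch of the check, assuming gene names are symbols (as in `adata.var_names`) and only the human and mouse prefixes apply; `pick_mt_prefix` is a hypothetical helper:

```python
def pick_mt_prefix(gene_names, candidates=('MT-', 'mt-')):
    """Hypothetical helper: return the prefix that matches the most gene names."""
    gene_names = list(gene_names)
    # Matching is case-sensitive, and the hyphen excludes genes such as MTOR
    hits = {p: sum(g.startswith(p) for g in gene_names) for p in candidates}
    best = max(hits, key=hits.get)
    if hits[best] == 0:
        raise ValueError('No mitochondrial genes matched; names may be Ensembl IDs')
    return best


print(pick_mt_prefix(['MT-CO1', 'MT-ND1', 'MTOR', 'ACTB']))  # MT-
print(pick_mt_prefix(['mt-Co1', 'mt-Nd1', 'Mtor', 'Actb']))  # mt-
```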

## Reference Materials

For detailed QC methodology, parameter rationale, and troubleshooting guidance, see `references/scverse_qc_guidelines.md`. This reference provides:
- Detailed explanations of each QC metric and why it matters
- Rationale for MAD-based thresholds and why they're better than fixed cutoffs
- Guidelines for interpreting QC visualizations (histograms, violin plots, scatter plots)
- Species-specific considerations for gene annotations
- When and how to adjust filtering parameters
- Advanced QC considerations (ambient RNA correction, doublet detection)

Load this reference when users need a deeper understanding of the methodology or when troubleshooting QC issues.

## Next Steps After QC

Typical downstream analysis steps:
- Ambient RNA correction (SoupX, CellBender)
- Doublet detection (scDblFinder)
- Normalization (log-normalization, scran)
- Feature selection and dimensionality reduction
- Clustering and cell type annotation
