# scverse Quality Control Guidelines

This document describes quality control (QC) best practices for single-cell RNA-seq data, following the recommendations of the scverse ecosystem.

## Quality Control Metrics

### Count Depth (Total Counts)
- **What it measures**: Total number of UMIs (or reads, for non-UMI protocols) per cell
- **Why it matters**: Low-count barcodes may be empty droplets, debris, or poorly captured cells
- **Typical range**: 500-50,000 counts per cell (varies by protocol)
- **Red flags**: Bimodal distributions may indicate a mix of high- and low-quality cells

### Gene Detection (Genes per Cell)
- **What it measures**: Number of genes with at least 1 count
- **Why it matters**: Strongly correlates with count depth; low values indicate poor capture
- **Typical range**: 200-5,000 genes per cell
- **Red flags**: Very low values (<200) suggest technical failures
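
Count depth and gene detection are both row-wise summaries of the count matrix. A minimal sketch, assuming a dense cells × genes layout; the toy values and the helper name `depth_and_genes` are hypothetical:

```python
# Hypothetical cells x genes UMI matrix (assumption: rows are cells).
counts = [
    [10, 0, 3, 7],
    [0, 0, 1, 0],
    [25, 4, 0, 11],
]


def depth_and_genes(matrix):
    """Return (total counts, detected genes) per cell. Hypothetical helper."""
    total_counts = [sum(row) for row in matrix]
    # A gene counts as detected when it has at least 1 count in that cell.
    n_genes = [sum(1 for c in row if c >= 1) for row in matrix]
    return total_counts, n_genes


total_counts, n_genes = depth_and_genes(counts)
print(total_counts)  # [20, 1, 40]
print(n_genes)       # [3, 1, 3]
```

On real (sparse) data, scanpy's `sc.pp.calculate_qc_metrics` reports the same quantities as `total_counts` and `n_genes_by_counts`.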

### Mitochondrial Content
- **What it measures**: Percentage of counts from mitochondrial genes
- **Why it matters**: High MT% often indicates stressed, apoptotic, or lysed cells; a ruptured membrane leaks cytoplasmic mRNA while mitochondrial transcripts are retained
- **Typical range**: <5% for most tissues, up to 10-15% for metabolically active cells
- **Species-specific patterns**:
  - Mouse: Genes start with 'mt-' (e.g., mt-Nd1, mt-Co1)
  - Human: Genes start with 'MT-' (e.g., MT-ND1, MT-CO1)
- **Context matters**: Some cell types (cardiomyocytes, neurons) naturally have higher MT content
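
MT% is the share of a cell's counts that fall on genes with the mitochondrial prefix. A small sketch, assuming gene symbols (not Ensembl IDs) as feature names; the counts and the helper name `pct_counts` are hypothetical:

```python
def pct_counts(row, genes, prefix):
    """Percentage of one cell's counts on genes starting with `prefix`.

    Hypothetical helper; `prefix` may be a string or a tuple of strings.
    """
    total = sum(row)
    if total == 0:
        return 0.0  # assumption: report 0% for barcodes with no counts
    subset = sum(c for g, c in zip(genes, row) if g.startswith(prefix))
    return 100 * subset / total


genes = ["MT-ND1", "MT-CO1", "ACTB", "MTOR"]
cell = [3, 2, 90, 5]  # hypothetical counts for a single human cell

print(pct_counts(cell, genes, "MT-"))  # 5.0
print(pct_counts(cell, genes, "mt-"))  # 0.0 (mouse prefix on human genes)
```

The hyphen and the case both matter: 'MT' without the hyphen would also match nuclear genes such as MTOR, and the wrong case silently yields 0%.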

### Ribosomal Content
- **What it measures**: Percentage of counts from ribosomal protein genes
- **Why it matters**: Can indicate cell state or contamination
- **Patterns**: Genes start with 'Rpl'/'RPL' (large subunit) or 'Rps'/'RPS' (small subunit)
- **Note**: High ribosomal content isn't always bad; metabolically active cells have more ribosomes

### Hemoglobin Content
- **What it measures**: Percentage of counts from hemoglobin genes
- **Why it matters**: Indicates red blood cell contamination in non-blood tissues
- **Patterns**: Genes matching '^Hb[^(p)]' or '^HB[^(P)]' (excludes Hbp1/HBP1)
- **When to use**: Particularly important for tissue samples (brain, liver, etc.)
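
The bracket in these patterns is a negated character class: the third character can be anything except '(', 'P', or ')'. That drops HBP1 but still lets other non-globin genes through. A quick check of the human pattern, where the gene list and the extra exclusion set are illustrative assumptions:

```python
import re

HB_HUMAN = re.compile(r"^HB[^(P)]")

genes = ["HBA1", "HBB", "HBP1", "HBEGF", "HBS1L", "ACTB"]
matched = [g for g in genes if HB_HUMAN.match(g)]
print(matched)  # ['HBA1', 'HBB', 'HBEGF', 'HBS1L']

# Assumption: an explicit, non-exhaustive list of non-globin matches to drop.
NON_GLOBIN = {"HBEGF", "HBS1L"}
hemoglobin = [g for g in matched if g not in NON_GLOBIN]
print(hemoglobin)  # ['HBA1', 'HBB']
```

Printing the matched genes once per dataset is a cheap way to see what the percentage actually includes.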

## MAD-Based Filtering Rationale

### Why MAD Instead of Fixed Thresholds?

Fixed thresholds (e.g., "remove cells with <500 genes") transfer poorly between datasets because:
- Different protocols yield different ranges
- Different tissues have different characteristics
- Different species have different gene counts
- Fixed thresholds are arbitrary and not data-driven

MAD (Median Absolute Deviation) adapts to your dataset and, because it is built from medians, is barely affected by the outliers it is meant to detect:
```
MAD = median(|X - median(X)|)
Outlier bounds = median ± n_MADs × MAD
```
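
These two formulas translate almost directly into code. A minimal sketch with the unscaled MAD as written above; the helper name `mad_bounds` and the values are hypothetical:

```python
from statistics import median


def mad_bounds(values, n_mads):
    """Return (lower, upper) = median -/+ n_mads * MAD. Hypothetical helper."""
    center = median(values)
    mad = median(abs(x - center) for x in values)  # unscaled MAD
    return center - n_mads * mad, center + n_mads * mad


values = [10, 11, 12, 13, 100]  # hypothetical metric with one extreme cell
lower, upper = mad_bounds(values, n_mads=3)
outliers = [x for x in values if x < lower or x > upper]

print(lower, upper)  # 9 15
print(outliers)      # [100]
```

Scaling conventions differ: `scipy.stats.median_abs_deviation` is unscaled by default, while R's `mad()` multiplies by 1.4826, so "3 MADs" is wider in R. If more than half the values are identical, the MAD is 0 and every other value is flagged.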

### Recommended MAD Thresholds

Following scverse best practices (deliberately permissive):

**5 MADs for count depth (log-transformed)**
- Very permissive to retain rare cell populations
- Catches extreme outliers (empty droplets, debris)
- Log transformation handles the typical right-skewed distribution

**5 MADs for gene counts (log-transformed)**
- Parallels count depth filtering
- Most informative when combined with count filtering
- Log transformation makes the distribution more symmetric, so symmetric bounds are meaningful

**3 MADs for mitochondrial percentage**
- More stringent because high MT% strongly indicates dying cells
- Uses raw percentages (not log-transformed)
- Combined with a hard threshold for extra stringency

**Hard threshold: 8% mitochondrial content**
- Additional filter beyond MAD-based detection
- Conservative cutoff that works across most tissues
- Adjust higher (10-15%) for metabolically active cell types
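
The four rules can be combined into one keep/drop decision per cell. This is a sketch rather than the workflow script: the use of `log1p`, the helper names, and the toy cells are all assumptions.

```python
from math import log1p
from statistics import median


def mad_outliers(values, n_mads):
    """Flag values beyond n_mads unscaled MADs. Hypothetical helper."""
    center = median(values)
    spread = n_mads * median(abs(x - center) for x in values)
    return [x > center + spread or x < center - spread for x in values]


def qc_keep(total_counts, n_genes, pct_mt, mt_hard=8.0):
    """Return True for cells that pass every filter. Hypothetical helper."""
    # Assumption: log1p is the log transform for counts and genes.
    bad_counts = mad_outliers([log1p(x) for x in total_counts], 5)
    bad_genes = mad_outliers([log1p(x) for x in n_genes], 5)
    # MT% uses raw percentages (not log-transformed).
    bad_mt = mad_outliers(pct_mt, 3)
    return [
        not (c or g or m or mt > mt_hard)
        for c, g, m, mt in zip(bad_counts, bad_genes, bad_mt, pct_mt)
    ]


# Hypothetical cells: index 5 looks like debris, index 6 like a dying cell.
total_counts = [4000, 4500, 5000, 5500, 6000, 50, 5200]
n_genes = [1800, 2000, 2100, 2200, 2400, 40, 2050]
pct_mt = [3.0, 3.5, 4.0, 4.5, 2.5, 4.0, 20.0]

keep = qc_keep(total_counts, n_genes, pct_mt)
print(keep)  # [True, True, True, True, True, False, False]
```

Returning a mask instead of deleting rows makes it easy to plot kept versus dropped cells before committing to the filter.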

### Why Be Permissive?

The default thresholds intentionally err on the side of keeping cells because:
1. **Rare populations**: Stringent filtering may remove rare but viable cell types
2. **Biological variation**: Some healthy cells naturally have extreme values
3. **Reversibility**: Easier to filter more later than to recover lost cells
4. **Downstream robustness**: Modern normalization methods handle moderate quality variation

## Interpreting QC Visualizations

### Histograms
- **Bimodal distributions**: May indicate mixing of cell types or quality issues
- **Long tails**: Common for count depth; MAD filtering handles this
- **Sharp cutoffs**: May indicate prior filtering or technical artifacts

### Violin Plots
- Show distribution shape and density
- Median (line) and mean (diamond) should be similar for symmetric distributions
- Wide distributions suggest high heterogeneity
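
The gap between mean and median can also be checked numerically. One option (an assumption here, not part of the scverse recommendations) is the nonparametric skew, (mean - median) / standard deviation; the counts are hypothetical:

```python
from math import log1p
from statistics import mean, median, pstdev


def nonparametric_skew(values):
    """(mean - median) / SD; near 0 for symmetric data. Hypothetical helper."""
    return (mean(values) - median(values)) / pstdev(values)


counts = [1000, 2000, 4000, 8000, 16000]  # hypothetical long right tail
raw_skew = nonparametric_skew(counts)
log_skew = nonparametric_skew([log1p(x) for x in counts])

print(round(raw_skew, 2))  # 0.4 (the tail pulls the mean above the median)
print(round(log_skew, 2))  # 0.0 (roughly symmetric after log1p)
```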

### Scatter Plots

**Counts vs Genes (colored by MT%)**
- Should show a strong positive correlation (R² > 0.8 is typical)
- Points deviating from the trend may be outliers
- High MT% cells often cluster at low counts/genes

**Counts vs MT%**
- Negative correlation expected (dying cells have fewer counts)
- Vertical stratification may indicate batch effects
- Cells with high counts + high MT% are suspicious

**Genes vs MT%**
- Similar to counts vs MT%, but often weaker correlation
- Useful for identifying cells with gene detection issues
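
The expected trends can be summarized with Pearson correlations alongside the plots. A rough sketch, assuming counts and genes are compared on a `log1p` scale; the values and the helper name `pearson_r` are hypothetical:

```python
from math import log1p, sqrt


def pearson_r(xs, ys):
    """Pearson correlation of two equal-length lists. Hypothetical helper."""
    mx, my = sum(xs) / len(xs), sum(ys) / len(ys)
    cov = sum((x - mx) * (y - my) for x, y in zip(xs, ys))
    sxx = sum((x - mx) ** 2 for x in xs)
    syy = sum((y - my) ** 2 for y in ys)
    return cov / sqrt(sxx * syy)


# Hypothetical per-cell metrics; log1p scaling is an assumption.
log_counts = [log1p(x) for x in [1000, 2000, 4000, 8000, 16000]]
log_genes = [log1p(x) for x in [600, 1100, 1900, 3000, 4200]]
pct_mt = [12.0, 8.0, 5.0, 4.0, 3.0]

r2_counts_genes = pearson_r(log_counts, log_genes) ** 2
r_counts_mt = pearson_r(log_counts, pct_mt)

print(r2_counts_genes > 0.8)  # True: strong counts vs genes trend
print(r_counts_mt < 0)        # True: MT% falls as depth rises
```

A single coefficient can hide distinct subpopulations, so it complements the scatter plots rather than replacing them.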

## Gene Filtering

After filtering cells, remove genes detected in fewer than 20 cells:
- **Why 20?**: Balances noise reduction with information retention
- **Benefits**: Reduces dataset size, speeds up computation, removes noisy genes
- **Trade-offs**: May lose very rare markers; adjust to 10 if studying rare populations
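
The trade-off is easy to see on a toy matrix. A minimal sketch, assuming a dense cells × genes layout; the matrix and the helper name `genes_to_keep` are hypothetical:

```python
def genes_to_keep(matrix, min_cells=20):
    """True for genes detected in at least `min_cells` cells. Hypothetical helper."""
    # zip(*matrix) iterates over columns (genes) of a cells x genes matrix.
    return [sum(1 for c in col if c > 0) >= min_cells for col in zip(*matrix)]


# Hypothetical 30 cells: a ubiquitous gene, a marker in 12 cells, a silent gene.
matrix = [[5, 1 if i < 12 else 0, 0] for i in range(30)]

print(genes_to_keep(matrix))                # [True, False, False]
print(genes_to_keep(matrix, min_cells=10))  # [True, True, False]
```

In scanpy, `sc.pp.filter_genes(adata, min_cells=20)` applies the same rule in place.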

## Species-Specific Considerations

### Mouse (Mus musculus)
- Mitochondrial genes: mt-* (lowercase)
- Ribosomal genes: Rpl*, Rps* (capitalized first letter)
- Hemoglobin genes: Hb* (but not Hbp1)

### Human (Homo sapiens)
- Mitochondrial genes: MT-* (uppercase)
- Ribosomal genes: RPL*, RPS* (all uppercase)
- Hemoglobin genes: HB* (but not HBP1)

### Other Species
Adjust gene name patterns in the script to match your organism's gene nomenclature. Consult Ensembl or your reference annotation for correct prefixes.
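
One way to keep the patterns adjustable is a per-species lookup table with a sanity check. This sketch is not the script's actual interface; the `PATTERNS` layout, `flag_genes`, and the decision to fail on zero mitochondrial matches are assumptions:

```python
import re

# Assumption: one regex per gene class; add an entry for each new organism.
PATTERNS = {
    "mouse": {"mt": r"^mt-", "ribo": r"^Rp[ls]", "hb": r"^Hb[^(p)]"},
    "human": {"mt": r"^MT-", "ribo": r"^RP[LS]", "hb": r"^HB[^(P)]"},
}


def flag_genes(genes, species):
    """Group gene symbols by QC class. Hypothetical helper."""
    flags = {
        name: [g for g in genes if re.match(pattern, g)]
        for name, pattern in PATTERNS[species].items()
    }
    # No MT matches usually means the wrong species or non-symbol gene IDs.
    if not flags["mt"]:
        raise ValueError(f"no mitochondrial genes matched for {species!r}")
    return flags


mouse_genes = ["mt-Nd1", "Rpl3", "Rps6", "Hbb-bs", "Hbp1", "Actb"]
flags = flag_genes(mouse_genes, "mouse")
print(flags)  # {'mt': ['mt-Nd1'], 'ribo': ['Rpl3', 'Rps6'], 'hb': ['Hbb-bs']}
```

Prefix matching is approximate; for example, the ribosomal prefix also catches the RPS6K kinase genes such as RPS6KA1.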

## When to Adjust Parameters

Consider adjusting filtering thresholds when:

**More stringent (lower MADs)**
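- High ambient RNA contamination suspected (stricter cell filters drop background-dominated barcodes but do not correct ambient counts in the cells you keep)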
- Many low-quality cells observed in visualizations
- Downstream analysis shows quality-driven clustering

**More permissive (higher MADs)**
- Studying rare cell populations
- Dataset has high technical quality
- Cell types naturally have extreme values (e.g., neurons with high MT%)

**Tissue-specific adjustments**
- Brain/neurons: May need higher MT% threshold (10-15%)
- Blood: Can be more stringent with MT% (5-8%)
- Tumor samples: Often need more permissive thresholds due to biological variation
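
Before changing a threshold, it can help to count how many cells each setting removes. A small sketch for MT%; the percentages and the helper name `n_removed` are hypothetical:

```python
from statistics import median


def n_removed(pct_mt, n_mads, hard_cutoff):
    """Cells outside the MAD bounds or above the hard cutoff. Hypothetical helper."""
    center = median(pct_mt)
    mad = median(abs(x - center) for x in pct_mt)
    # A cell is removed if it fails either test.
    return sum(
        1 for x in pct_mt if abs(x - center) > n_mads * mad or x > hard_cutoff
    )


pct_mt = [2, 3, 4, 4, 5, 6, 7, 9, 12, 25]  # hypothetical; median 5.5, MAD 2.0
sweep = {
    (n, hard): n_removed(pct_mt, n, hard) for n in (3, 5) for hard in (8, 15)
}
print(sweep)  # {(3, 8): 3, (3, 15): 2, (5, 8): 3, (5, 15): 1}
```

In this toy sample, raising the MADs from 3 to 5 changes nothing while the 8% cutoff is in place, so a more permissive setup has to relax the hard cutoff.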

## Advanced QC Considerations

### Not Included in This Workflow

**Ambient RNA correction**
- Tools: SoupX, CellBender, DecontX
- When: High background RNA in droplet-based data
- Effect: Estimates and subtracts counts from cell-free RNA released by lysed cells

**Doublet detection**
- Tools: scDblFinder, Scrublet, DoubletFinder
- When: Always recommended for droplet-based data
- Effect: Identifies and removes multiplets (2+ cells in one droplet)

**Cell cycle scoring**
- Tool: scanpy's score_genes_cell_cycle
- When: Cell cycle effects confound biological signal
- Effect: Allows regressing out or accounting for cell cycle phase

**Batch correction**
- Tools: Harmony, scVI, ComBat
- When: Integrating data from multiple batches/experiments
- Effect: Aims to remove technical batch effects while preserving biological variation

## References

- scverse Best Practices: https://www.sc-best-practices.org/preprocessing_visualization/quality_control.html
- Luecken & Theis (2019): Current best practices in single-cell RNA-seq analysis
- Osorio & Cai (2021): Systematic determination of the mitochondrial proportion in human and mouse genomes
- Germain et al. (2020): Doublet identification in single-cell sequencing data using scDblFinder
