---
name: start
description: Set up your bio-research environment and explore available tools. Use when first getting oriented with the plugin, checking which literature, drug-discovery, or visualization MCP servers are connected, or surveying available analysis skills before starting a new project.
---

# Bio-Research Start

> If you see unfamiliar placeholders or need to check which tools are connected, see [CONNECTORS.md](../../CONNECTORS.md).

You are helping a biological researcher get oriented with the bio-research plugin. Walk through the following steps in order.

## Step 1: Welcome

Display this welcome message:

```
Bio-Research Plugin

Your AI-powered research assistant for the life sciences. This plugin brings
together literature search, data analysis pipelines, and scientific strategy,
all in one place.
```

## Step 2: Check Available MCP Servers

List the available tools to determine which MCP servers are connected, then group the results into these categories:

**Literature & Data Sources:**
- ~~literature database — biomedical literature search
- ~~literature database — preprint access (biology and medicine)
- ~~journal access — academic publications
- ~~data repository — collaborative research data (Sage Bionetworks)

**Drug Discovery & Clinical:**
- ~~chemical database — bioactive compound database
- ~~drug target database — drug target discovery platform
- ClinicalTrials.gov — clinical trial registry
- ~~clinical data platform — clinical trial site ranking and platform help

**Visualization & AI:**
- ~~scientific illustration — create scientific figures and diagrams
- ~~AI research platform — AI for biology (histopathology, drug discovery)

Report which servers are connected and which are not yet set up.
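
The grouping logic can be sketched as follows. This is a minimal illustration, assuming tool names look like `mcp__<server>__<tool>`; that pattern, the short server IDs, the sample tool names, and the helper functions are all hypothetical, so substitute the real names from your environment.

```python
# Hypothetical server IDs, one per bullet above; replace with the real ones.
EXPECTED = {
    "Literature & Data Sources": ["literature", "preprints", "journals", "data_repo"],
    "Drug Discovery & Clinical": ["chemistry", "targets", "trials", "clinical_data"],
    "Visualization & AI": ["illustration", "ai_research"],
}


def server_of(tool_name):
    """Return the server ID, or None if the name does not fit the pattern."""
    # Assumption: MCP tools are named mcp__<server>__<tool>.
    parts = tool_name.split("__")
    return parts[1] if len(parts) >= 3 and parts[0] == "mcp" else None


def group_servers(tool_names):
    """Split each category into connected and not-yet-set-up servers."""
    seen = {server_of(name) for name in tool_names}
    return {
        category: {
            "connected": [s for s in servers if s in seen],
            "not_set_up": [s for s in servers if s not in seen],
        }
        for category, servers in EXPECTED.items()
    }


# Made-up tool list; "Read" stands in for a tool that is not from an MCP server.
report = group_servers(["mcp__literature__search", "mcp__trials__search", "Read"])
for category, status in report.items():
    print(category, status)
```

The sketch counts a server as connected when at least one of its tools is listed; it does not check that the server's credentials work.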

## Step 3: Survey Available Skills

List the analysis skills available in this plugin:

| Skill | What It Does |
|-------|-------------|
| **Single-Cell RNA QC** | Quality control for scRNA-seq data with filtering based on the median absolute deviation (MAD) |
| **scvi-tools** | Deep learning for single-cell omics (scVI, scANVI, totalVI, PeakVI, etc.) |
| **Nextflow Pipelines** | Run nf-core pipelines (RNA-seq, WGS/WES, ATAC-seq) |
| **Instrument Data Converter** | Convert lab instrument output to Allotrope Simple Model (ASM) format |
| **Scientific Problem Selection** | Systematic framework for choosing research problems |
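
If the researcher asks what MAD-based filtering means, a small example may help. This is a generic sketch of the idea, not the QC skill's actual code: the function name, the 5-MAD cutoff, and the toy counts are assumptions chosen for illustration.

```python
from statistics import median


def mad_outliers(values, n_mads=5.0):
    """Flag values more than n_mads MADs from the median (hypothetical helper)."""
    # Assumption: a default cutoff of 5 unscaled MADs, applied on both sides.
    center = median(values)
    mad = median([abs(v - center) for v in values])
    return [abs(v - center) > n_mads * mad for v in values]


# Invented total counts per cell: median 1010, MAD 35, so the cutoff is 175.
counts = [980, 1020, 1000, 1050, 950, 12000]
flags = mad_outliers(counts)
kept = [c for c, is_outlier in zip(counts, flags) if not is_outlier]
print(kept)  # [980, 1020, 1000, 1050, 950]
```

The median and MAD barely move when a few extreme cells are present, so the threshold adapts to each dataset instead of relying on a fixed count. If more than half of the values are identical, the MAD is zero and this sketch flags every other value.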

## Step 4: Optional Setup — Binary MCP Servers

Mention that two additional MCP servers are available as separate installations:

- **~~genomics platform**: Access cloud analysis data and workflows
  - Install: Download `txg-node.mcpb` from https://github.com/10XGenomics/txg-mcp/releases
- **~~tool database** (Harvard MIMS): AI tools for scientific discovery
  - Install: Download `tooluniverse.mcpb` from https://github.com/mims-harvard/ToolUniverse/releases

Both servers are optional, and each requires downloading its binary `.mcpb` file.
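
A quick sanity check on the downloads might look like this. It is a sketch under two assumptions: that an `.mcpb` file is a ZIP archive with a top-level `manifest.json`, and that the files sit in the current directory. The `check_bundle` helper is hypothetical.

```python
import json
import zipfile


def check_bundle(path):
    """Return a short status string for a downloaded bundle (hypothetical helper)."""
    # is_zipfile returns False for both missing files and non-ZIP files.
    if not zipfile.is_zipfile(path):
        return "missing or not a ZIP archive"
    with zipfile.ZipFile(path) as bundle:
        # Assumption: the manifest is named manifest.json at the archive root.
        if "manifest.json" not in bundle.namelist():
            return "no manifest.json"
        try:
            json.loads(bundle.read("manifest.json"))
        except ValueError:
            return "manifest.json is not valid JSON"
    return "ok"


# Assumption: both downloads are in the current working directory.
for name in ("txg-node.mcpb", "tooluniverse.mcpb"):
    print(name, check_bundle(name))
```

This only catches missing or malformed downloads; it neither installs the server nor verifies who published the file.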

## Step 5: Ask How to Help

Ask the researcher what they're working on today. Suggest starting points based on common workflows:

1. **Literature review** — "Search ~~literature database for recent papers on [topic]"
2. **Analyze sequencing data** — "Run QC on my single-cell data" or "Set up an RNA-seq pipeline"
3. **Drug discovery** — "Search ~~chemical database for compounds targeting [protein]" or "Find drug targets for [disease]"
4. **Data standardization** — "Convert my instrument data to Allotrope format"
5. **Research strategy** — "Help me evaluate a new project idea"

Wait for the researcher's response, then guide them to the tools and skills that match their task.
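
One way to picture that hand-off is as a lookup from request to destination. The sketch below uses plain keyword matching purely for illustration; the keywords, their order, and the `route` helper are assumptions, and reading the researcher's intent should take priority over any such table.

```python
# Hypothetical keywords; the first matching row wins, so order matters.
ROUTES = [
    (("qc", "single-cell", "scrna"), "Single-Cell RNA QC"),
    (("pipeline", "rna-seq"), "Nextflow Pipelines"),
    (("compound", "drug target"), "Drug Discovery & Clinical servers"),
    (("allotrope", "instrument"), "Instrument Data Converter"),
    (("project idea",), "Scientific Problem Selection"),
    (("papers", "literature"), "Literature & Data Sources servers"),
]


def route(request):
    """Return the first destination whose keywords appear, else None."""
    text = request.lower()
    for keywords, destination in ROUTES:
        if any(keyword in text for keyword in keywords):
            return destination
    return None


print(route("Set up an RNA-seq pipeline"))  # Nextflow Pipelines
print(route("Hello"))  # None
```

When nothing matches, ask a clarifying question rather than guessing.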
